## Contributing to documentation

The documentation for the CLI lives at [platform.claude.com/docs/en/api/sdks/cli](https://platform.claude.com/docs/en/api/sdks/cli). To suggest changes, open an issue.

## Setting up the environment

To set up the repository, run:

```sh
$ ./scripts/bootstrap
$ ./scripts/lint
```

These commands install all required dependencies and build the CLI.


## Modifying/Adding code

Most of the CLI's command code is generated from the API spec. Manual changes to generated code persist across regenerations, but they may cause merge conflicts with changes from the generator.
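
After resolving such a conflict, it can help to confirm that no conflict markers were left behind. A minimal sketch, assuming Git's default seven-character markers and a `grep` that supports `--include` (GNU and BSD versions do); `find_conflict_markers` is a hypothetical helper, not a script in this repository:

```sh
# Hypothetical helper: list Go files that still contain conflict markers.
# Searches the directory given as $1, or the current directory by default.
find_conflict_markers() {
  # -r recurses, -l prints only file names, -E enables the extended regex.
  # Assumes Git's default markers: seven "<" or ">" at the start of a line.
  grep -rlE --include='*.go' '^(<{7}|>{7})( |$)' "${1:-.}"
}
```

Run `find_conflict_markers` from the repository root; no output means no markers were found.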

## Running the CLI locally

Use the `scripts/run` script to build and run the CLI from source:

```sh
$ ./scripts/run messages create --help
```

To produce a standalone binary instead, run `./scripts/build`, which places an `ant` binary in the repository root.
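
One way to check a fresh build is to run the same help command through the binary. A minimal sketch, assuming you are in the repository root and that `./ant` accepts the same arguments as `./scripts/run`; `build_and_smoke_test` is a hypothetical name:

```sh
# Hypothetical helper: build the binary, then confirm that it starts.
build_and_smoke_test() {
  # Stop early so a stale binary is not tested after a failed build.
  ./scripts/build || return 1
  # Assumes ./ant takes the same arguments as ./scripts/run.
  ./ant messages create --help
}
```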

## Linking different Go SDK versions

The CLI is built on the [Anthropic Go SDK](https://github.com/anthropics/anthropic-sdk-go). You can link the CLI against a different version of the SDK using the `./scripts/link` script.

To link to a specific version from a repository (version can be a branch, git tag, or commit hash):

```sh
$ ./scripts/link github.com/org/repo@version
```

To link to a local copy of the SDK:

```sh
$ ./scripts/link ../path/to/anthropic-go
```

If you run the link script without any arguments, it defaults to `../anthropic-go`. Run `./scripts/unlink` to undo the link.
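
A typical round trip is to link, run the tests, and unlink again so the temporary link is not committed by accident. A minimal sketch, assuming each script exits non-zero on failure; `test_against_sdk` is a hypothetical helper, not part of this repository:

```sh
# Hypothetical helper: run the test suite against another SDK version.
test_against_sdk() {
  # Arguments are forwarded as-is; with none, the link script uses its default.
  ./scripts/link "$@" || return 1
  # Record the test result instead of returning, so the unlink step still runs.
  # Assumes the scripts exit non-zero on failure.
  test_status=0
  ./scripts/test || test_status=$?
  ./scripts/unlink
  return "$test_status"
}
```

For example, `test_against_sdk ../path/to/anthropic-go` tests against a local copy and returns the exit code of the test run.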

## Running tests

Tests run against a mock server built from the OpenAPI spec. In most cases, the test script manages the mock server for you:

```sh
$ ./scripts/test
```

To run the mock server yourself (for example, to run the CLI against it manually), use:

```sh
$ ./scripts/mock
```
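
If you script against the mock server, you may need to wait until it accepts connections. A minimal polling sketch, assuming `curl` is installed and that you know the address the server listens on; `wait_for_mock` and its parameters are hypothetical:

```sh
# Hypothetical helper: poll a URL until it answers or the attempts run out.
# $1 is the mock server URL (an assumption you supply); $2 is the attempt count.
wait_for_mock() {
  url=$1
  attempts=${2:-30}
  while [ "$attempts" -gt 0 ]; do
    # Without -f, curl succeeds on any HTTP response, including a 404.
    if curl -s -o /dev/null --max-time 2 "$url"; then
      return 0
    fi
    attempts=$((attempts - 1))
    sleep 1
  done
  echo "mock server did not respond at $url" >&2
  return 1
}
```

Start `./scripts/mock` in one terminal, then call `wait_for_mock` with the server's address in another. Any HTTP response counts as ready, because the root path may not be a route in the spec.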

## Formatting

This repository uses the standard `gofmt` code formatter:

```sh
$ ./scripts/format
```
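
To check formatting without rewriting any files, `gofmt -l` lists the files whose formatting differs from its output. A minimal sketch, assuming `gofmt` is on your `PATH`; `check_format` is a hypothetical helper:

```sh
# Hypothetical helper: fail if any Go file under the current directory needs formatting.
check_format() {
  # gofmt -l exits zero even when it lists files, so inspect its output.
  unformatted=$(gofmt -l .) || return 1
  if [ -n "$unformatted" ]; then
    printf 'Needs formatting:\n%s\n' "$unformatted" >&2
    return 1
  fi
}
```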

## Re-recording the README demo

The demo GIF at the top of the README is recorded with [VHS](https://github.com/charmbracelet/vhs) from [`.github/demo.tape`](.github/demo.tape). After changing the tape or the examples it shows, re-record it with:

```sh
$ ./scripts/record-demo
```
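
It may be worth reviewing what the recording changed afterward. A minimal sketch; `record_demo` is a hypothetical wrapper:

```sh
# Hypothetical wrapper: re-record, then list changed files.
record_demo() {
  ./scripts/record-demo || return 1
  # Show the working tree status so the new GIF can be reviewed before committing.
  git status --short
}
```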

## License

By contributing to this repository, you agree that your contributions are licensed under the Apache License, Version 2.0 (see [LICENSE](LICENSE)).
