# ant — Claude Platform CLI

[![GitHub release](https://img.shields.io/github/v/release/anthropics/anthropic-cli)](https://github.com/anthropics/anthropic-cli/releases)
[![Homebrew](https://img.shields.io/badge/homebrew-anthropics%2Ftap%2Fant-FBB040?logo=homebrew&logoColor=white)](https://github.com/anthropics/homebrew-tap)

`ant` is the official CLI for the [Claude Platform](https://platform.claude.com/docs/en/api). It puts the Claude API in your terminal: send messages, manage agents and sessions, upload files, and script against every API endpoint.

![Demo of the ant CLI](.github/demo.gif)

## Documentation

Full documentation is available at **[platform.claude.com/docs/en/api/sdks/cli](https://platform.claude.com/docs/en/api/sdks/cli)**.

## Installation

<!-- x-release-please-start-version -->

### Installing with Homebrew

```sh
brew install anthropics/tap/ant
```

### Installing with Go

To install or test the CLI from source, you need [Go](https://go.dev/doc/install) 1.22 or later.

```sh
go install 'github.com/anthropics/anthropic-cli/v2/cmd/ant@latest'
```

`go install` places the binary in your Go bin directory:

- **Default location**: `$HOME/go/bin` (or `$GOPATH/bin` if `GOPATH` is set, or `$GOBIN` if `GOBIN` is set)
- **Check your path**: Run `go env GOPATH` to see the base directory

If your shell can't find `ant` after installation, add the Go bin directory to your `PATH`:

```sh
# Add to your shell profile (.zshrc, .bashrc, etc.)
export PATH="$PATH:$(go env GOPATH)/bin"
```
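
That line assumes the binary went to `$GOPATH/bin`. If you set `GOBIN`, or your `GOPATH` lists several directories, a sketch like this one should find the right place. The helper name `go_bin_dir` is hypothetical, and the `:` separator assumes macOS or Linux.

```sh
# Hypothetical helper: print the directory `go install` writes binaries to.
go_bin_dir() {
  gobin="$(go env GOBIN)"
  if [ -n "$gobin" ]; then
    # An explicit GOBIN wins over GOPATH.
    printf '%s\n' "$gobin"
  else
    # Otherwise use bin/ under the first GOPATH entry (assumes ':' as the separator).
    gopath="$(go env GOPATH)"
    printf '%s/bin\n' "${gopath%%:*}"
  fi
}
```

With the function in your shell profile, `export PATH="$PATH:$(go_bin_dir)"` covers both cases.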

<!-- x-release-please-end -->

## Getting started

Log in with your Claude Console account:

```sh
ant auth login
```

Or set the `ANTHROPIC_API_KEY` environment variable to an API key from the [Claude Console](https://platform.claude.com/settings/keys).
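
One way to set the variable without typing the key into your shell history is to read it from a file. This is a minimal sketch; the helper name `load_api_key` and the idea of keeping the key in a file are assumptions, not something the CLI requires.

```sh
# Hypothetical helper: read the key from the file named by $1 and export it,
# so child processes such as ant can see it.
load_api_key() {
  ANTHROPIC_API_KEY="$(cat "$1")" || return 1  # fail if the file can't be read
  export ANTHROPIC_API_KEY
}
```

For example, `load_api_key ~/.anthropic-key && ant auth status`, where the file path is a placeholder.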

To hand the CLI a key from a secret manager without putting it in the environment, pipe it on stdin:

```sh
op read op://vault/anthropic/api-key | ant --api-key-stdin models list
```

Then send your first message:

```sh
ant messages create \
  --max-tokens 1024 \
  --message '{role: user, content: "Hello, Claude"}' \
  --model claude-opus-5-6
```

Structured flags accept relaxed JSON or YAML, so unquoted keys are fine.
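
As a sketch, the three values below should describe the same message. The helper name `send_message` and the variable names are hypothetical, and it is an assumption that strict JSON and multi-line YAML are accepted alongside the relaxed form.

```sh
# Three spellings of one message (assumed to be equivalent for --message).
relaxed='{role: user, content: "Hello, Claude"}'
strict='{"role": "user", "content": "Hello, Claude"}'
yaml='role: user
content: Hello, Claude'

# Hypothetical helper: pass $1 to --message as a single, unmodified argument.
send_message() {
  ant messages create \
    --max-tokens 1024 \
    --message "$1" \
    --model claude-opus-5-6
}
```

Call it as `send_message "$relaxed"`, `send_message "$strict"` or `send_message "$yaml"`. The double quotes matter: without them the shell splits the value into several arguments.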

### Claude Models on Google Cloud (Anthropic managed)

Sign in with Google and name your workspace; the CLI then sends requests through the Google Cloud gateway and keeps the Google access token fresh:

```sh
gcloud auth application-default login

export ANTHROPIC_GOOGLE_CLOUD_PROJECT=my-project
export ANTHROPIC_GOOGLE_CLOUD_WORKSPACE_ID=wrkspc_...
ant models list
```

- **Flags**: The same settings are available as `--google-cloud-project`, `--google-cloud-workspace-id` and `--google-cloud-location` (default `global`). The project defaults to the one your Google credentials carry.
- **Credentials**: The CLI uses whatever Google's Application Default Credentials find, including a service account key named by `GOOGLE_APPLICATION_CREDENTIALS`.
- **Precedence**: An API key, an auth token or a profile named with `--profile` takes precedence; `ant auth status` shows which is in use.
- **Base URL**: Google credentials are sent only to the gateway, so `--base-url` and `ANTHROPIC_BASE_URL` are not used. `--google-cloud-base-url` (`ANTHROPIC_GOOGLE_CLOUD_BASE_URL`) overrides the gateway URL.
- **Limitations**: `ant beta:worker` is not supported on Google Cloud.
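
For unattended use, the flags and a service account key can be combined roughly as follows. The wrapper name `ant_gcp` is hypothetical, and it assumes these flags go before the subcommand, as `--api-key-stdin` does.

```sh
# Hypothetical wrapper. Usage: ant_gcp KEY_FILE PROJECT WORKSPACE_ID COMMAND...
# The ( ) body runs in a subshell, so your own environment is left unchanged.
ant_gcp() (
  export GOOGLE_APPLICATION_CREDENTIALS="$1"
  project="$2"
  workspace="$3"
  shift 3
  # An API key would take precedence over the Google credentials, so drop it.
  unset ANTHROPIC_API_KEY
  # Assumption: these flags are accepted before the subcommand.
  ant --google-cloud-project "$project" \
    --google-cloud-workspace-id "$workspace" "$@"
)
```

For example, `ant_gcp ./service-account.json my-project wrkspc_... models list`, where the key file name is a placeholder.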

### Claude Platform on AWS

Name your region and workspace; the CLI then sends requests through the Claude Platform on AWS gateway, signed with your AWS credentials:

```sh
export AWS_REGION=us-east-1
export ANTHROPIC_AWS_WORKSPACE_ID=wrkspc_...
ant models list
```

- **Flags**: The same settings are available as `--aws-region` and `--aws-workspace-id`. The region defaults to `AWS_REGION`, then `AWS_DEFAULT_REGION`.
- **Selection**: Either flag, `ANTHROPIC_AWS_WORKSPACE_ID` or an AWS API key selects AWS. `AWS_REGION` and `AWS_PROFILE` on their own don't, since most AWS machines set them for other reasons.
- **Credentials**: The CLI uses whatever the AWS default credential chain finds, including `AWS_PROFILE`, environment keys and an IAM role. To use an API key generated in the AWS Console instead, set `ANTHROPIC_AWS_API_KEY` or pipe the key to `--aws-api-key-stdin`. The key works only in the region it was generated in, so set the region to match.
- **Precedence**: `ANTHROPIC_API_KEY`, an auth token, a profile named with `--profile` and Google Cloud settings all take precedence; `ant auth status` shows which is in use.
- **Base URL**: AWS credentials are sent only to the gateway, so `--base-url` and `ANTHROPIC_BASE_URL` are not used. `--aws-base-url` (`ANTHROPIC_AWS_BASE_URL`) overrides the gateway URL.
- **Limitations**: `ant beta:worker` is not supported on AWS.
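
Piping an AWS Console key while pinning its region might look like this sketch. The wrapper name `ant_aws_key` and the `op://` path are hypothetical; it also assumes the flags go before the subcommand and that `ANTHROPIC_AWS_WORKSPACE_ID` is already exported.

```sh
# Hypothetical wrapper. Usage: ant_aws_key REGION COMMAND...
# The ( ) body runs in a subshell, so your own environment is left unchanged.
ant_aws_key() (
  region="$1"  # must be the region the key was generated in
  shift
  # ANTHROPIC_API_KEY would take precedence over the AWS key, so drop it.
  unset ANTHROPIC_API_KEY
  # The op:// path is a placeholder; flag placement is an assumption.
  op read op://vault/aws/claude-api-key |
    ant --aws-region "$region" --aws-api-key-stdin "$@"
)
```

For example, `ant_aws_key us-east-1 models list`. The key travels over the pipe, so it never lands in the environment.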

### Claude in Microsoft Foundry

Name your resource and set an API key from the Foundry portal. The CLI then sends requests to that resource:

```sh
export ANTHROPIC_FOUNDRY_RESOURCE=my-resource
export ANTHROPIC_FOUNDRY_API_KEY=...
ant messages create \
  --max-tokens 1024 \
  --message '{role: user, content: "Hello, Claude"}' \
  --model claude-opus-5-6
```

`--model` takes the name of your deployment, which defaults to the model ID. To use Microsoft Entra ID instead of an API key, set an access token:

```sh
export ANTHROPIC_FOUNDRY_AUTH_TOKEN="$(az account get-access-token --resource https://ai.azure.com --query accessToken -o tsv)"
```

The CLI doesn't refresh the token, so set it again when it expires.
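
One way around manual renewal is to ask `az` for a token on every call. A minimal sketch, assuming you are signed in to the Azure CLI and `ANTHROPIC_FOUNDRY_RESOURCE` is exported; the wrapper name `ant_foundry` is hypothetical.

```sh
# Hypothetical wrapper: fetch a token, then run ant with the given arguments.
# The ( ) body runs in a subshell, so the token is not left in your shell.
ant_foundry() (
  # Stop here if az fails, rather than calling ant with an empty token.
  ANTHROPIC_FOUNDRY_AUTH_TOKEN="$(az account get-access-token \
    --resource https://ai.azure.com --query accessToken -o tsv)" || exit 1
  export ANTHROPIC_FOUNDRY_AUTH_TOKEN
  ant "$@"
)
```

Use `ant_foundry` wherever you would type `ant`. The cost is one extra `az` call per command.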

- **Flags**: `--foundry-resource` also sets the resource. `--foundry-api-key-stdin` and `--foundry-auth-token-stdin` read the key or the token from standard input.
- **Selection**: A key, a token or `--foundry-resource` selects Foundry. `ANTHROPIC_FOUNDRY_RESOURCE` on its own doesn't, since a Claude Code setup can export it with no key or token.
- **Credentials**: When both a key and a token are set, the piped one is used. When both come from the environment, the token is used, as in Claude Code, and the CLI prints a note.
- **Precedence**: `ANTHROPIC_API_KEY`, an auth token, a profile named with `--profile`, Google Cloud settings and AWS settings all take precedence; `ant auth status` shows which is in use.
- **Base URL**: Foundry credentials are sent only to your resource, so `--base-url` and `ANTHROPIC_BASE_URL` are not used. `ANTHROPIC_CUSTOM_HEADERS` is not applied either. To send requests to another URL, set `--foundry-base-url` (`ANTHROPIC_FOUNDRY_BASE_URL`) in place of the resource, and include the `/anthropic` path.
- **Limitations**: [Claude in Microsoft Foundry](https://platform.claude.com/docs/en/build-with-claude/claude-in-microsoft-foundry) lists the features available there. `ant beta:worker` is not supported on Foundry.
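
Swapping the resource for another URL could be sketched as follows, assuming a Foundry key or token is already exported and that the other host serves the API under `/anthropic`. The wrapper name `ant_foundry_at` is hypothetical.

```sh
# Hypothetical wrapper. Usage: ant_foundry_at HOST_URL COMMAND...
# The ( ) body runs in a subshell, so your own environment is left unchanged.
ant_foundry_at() (
  # The base URL is set in place of the resource, so clear the resource.
  unset ANTHROPIC_FOUNDRY_RESOURCE
  # Drop one trailing slash, then append the /anthropic path
  # (assumes $1 doesn't already end with it).
  export ANTHROPIC_FOUNDRY_BASE_URL="${1%/}/anthropic"
  shift
  ant "$@"
)
```

For example, `ant_foundry_at https://proxy.example.com auth status`, where the host is a placeholder.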

### Amazon Bedrock

Name your region. The CLI then sends requests to Amazon Bedrock in that region, signed with your AWS credentials:

```sh
export ANTHROPIC_BEDROCK_REGION=us-east-1
ant beta:bedrock:agents list
```

- **Selection**: `--bedrock-region` also sets the region. Nothing else selects Bedrock: `AWS_REGION`, `AWS_PROFILE` and `AWS_BEARER_TOKEN_BEDROCK` on their own don't, since AWS machines set them for other tools.
- **Credentials**: The CLI uses whatever the AWS default credential chain finds, including `AWS_PROFILE`, environment keys and an IAM role. If `AWS_BEARER_TOKEN_BEDROCK` is set, the CLI sends its value as a bearer token instead of signing requests, so unset it to sign with AWS credentials.
- **Precedence**: `ANTHROPIC_API_KEY`, an auth token, a profile named with `--profile`, Google Cloud settings, AWS settings and Foundry settings all take precedence; `ant auth status` shows which is in use.
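
Taken together, the precedence rules form a single order, with Bedrock last. The sketch below models that order for environment variables only and ignores flags, piped credentials, auth tokens, profiles and Workload Identity Federation variables. It is not the CLI's code: the name `guess_provider` and its output labels are hypothetical.

```sh
# Hypothetical model of the precedence order; the first match wins.
guess_provider() {
  if [ -n "${ANTHROPIC_API_KEY:-}" ]; then
    echo "api-key"
  elif [ -n "${ANTHROPIC_GOOGLE_CLOUD_WORKSPACE_ID:-}" ]; then
    echo "google-cloud"
  elif [ -n "${ANTHROPIC_AWS_WORKSPACE_ID:-}${ANTHROPIC_AWS_API_KEY:-}" ]; then
    echo "aws"           # AWS_REGION and AWS_PROFILE alone don't count
  elif [ -n "${ANTHROPIC_FOUNDRY_API_KEY:-}${ANTHROPIC_FOUNDRY_AUTH_TOKEN:-}" ]; then
    echo "foundry"       # ANTHROPIC_FOUNDRY_RESOURCE alone doesn't count
  elif [ -n "${ANTHROPIC_BEDROCK_REGION:-}" ]; then
    # The bearer token changes how Bedrock requests authenticate,
    # but doesn't select Bedrock by itself.
    if [ -n "${AWS_BEARER_TOKEN_BEDROCK:-}" ]; then
      echo "bedrock (bearer token)"
    else
      echo "bedrock (signed)"
    fi
  else
    echo "none"
  fi
}
```

Treat the result as a hint; `ant auth status` remains the source of truth.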

The `beta:bedrock:*` commands go to `https://bedrock.{region}.amazonaws.com/anthropic`. They run only on Bedrock: when other credentials are in use, they stop before sending anything and name those credentials. The one exception is when you pass `--base-url` on the command line and the credentials in use are ones that are sent to that URL.

Other commands go to `https://bedrock-runtime.{region}.amazonaws.com`, which serves `ant messages create`. There, `--model` takes a Bedrock model ID, such as `us.anthropic.claude-sonnet-5-6`. `--workspace-id` (`ANTHROPIC_WORKSPACE_ID`) is still sent as the `anthropic-workspace-id` header.
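
Sending the earlier "Hello, Claude" message through Bedrock might then look like this sketch. The helper name `bedrock_hello` is hypothetical; it assumes that no higher-precedence credentials are set.

```sh
# Hypothetical helper. Usage: bedrock_hello REGION BEDROCK_MODEL_ID
bedrock_hello() {
  ANTHROPIC_BEDROCK_REGION="$1" ant messages create \
    --max-tokens 1024 \
    --message '{role: user, content: "Hello, Claude"}' \
    --model "$2"
}
```

For example, `bedrock_hello us-east-1 us.anthropic.claude-sonnet-5-6`.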

AWS credentials are sent only to Bedrock, so `--base-url` and `ANTHROPIC_BASE_URL` are not used. `ANTHROPIC_CUSTOM_HEADERS` is not applied either. To send requests to another URL, set `--bedrock-base-url` (`ANTHROPIC_BEDROCK_BASE_URL`). It replaces both URLs and is used exactly as given, so include the `/anthropic` path if the `beta:bedrock:*` commands need it there.

`ant beta:worker` is not supported on Bedrock. To attach to a session there, run `ant beta:bedrock:sessions connect` in place of `ant beta:sessions connect`.

`ant apply` manages agents and memory stores on Bedrock from the same files it uses elsewhere, and sends its requests to the same URL as the `beta:bedrock:*` commands. It stops when it reaches a skill, an environment, a vault or a deployment, because Bedrock doesn't have those.
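
The Bedrock routing rules can be summarized as a small lookup. This is a model of the behavior described in this section, not the CLI's code; the name `bedrock_url` is hypothetical, and only the environment form of the override is considered.

```sh
# Hypothetical model. Usage: bedrock_url REGION COMMAND
bedrock_url() {
  # The override replaces both URLs and is used exactly as given.
  if [ -n "${ANTHROPIC_BEDROCK_BASE_URL:-}" ]; then
    printf '%s\n' "$ANTHROPIC_BEDROCK_BASE_URL"
    return
  fi
  case "$2" in
    # beta:bedrock:* and apply share one endpoint.
    beta:bedrock:* | apply) printf 'https://bedrock.%s.amazonaws.com/anthropic\n' "$1" ;;
    # Everything else goes to the runtime endpoint.
    *) printf 'https://bedrock-runtime.%s.amazonaws.com\n' "$1" ;;
  esac
}

# With ANTHROPIC_BEDROCK_BASE_URL unset:
bedrock_url us-east-1 apply     # https://bedrock.us-east-1.amazonaws.com/anthropic
bedrock_url us-east-1 messages  # https://bedrock-runtime.us-east-1.amazonaws.com
```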

## Requirements

macOS, Linux, or Windows.

## Contributing

See [CONTRIBUTING.md](./CONTRIBUTING.md). The [`sandboxes/`](./sandboxes/README.md) directory holds the pieces for running Claude Managed Agents self-hosted sandboxes; it is a separate Go module with its own README.

## License

This project is licensed under the Apache License, Version 2.0. See the [LICENSE](LICENSE) file for details. Versions released before the change from the MIT License, and third-party contributions merged before it, remain under the MIT License. See [LICENSE-MIT](LICENSE-MIT).
