# Review instructions

## Report these as Important, in addition to functional bugs

- A violation of this repository's `CLAUDE.md`. Quote the rule
- A new public name, parameter or option that the PR description does not list
- A new hand-written public name, parameter or option with a word in the wrong
  case, unless it overrides or implements an existing one, or is the same option
  on another client. In PascalCase and camelCase:
  - An initialism must be in capitals (`APIKey`, `UserID`), unless it starts a camelCase name
  - A product name that isn't an initialism must keep its capitals (`GitLab`)
- A behavior change that still applies with the PR's feature switched off
- A client-side copy of validation that the API does
- A new runtime check that the code could go on without: either a check of an
  API response, including a model's tool input, or a type check of input the
  caller's types cover, even in a language that doesn't enforce those types. A
  clearer error for a value that would fail anyway isn't a reason to add one,
  and neither is being more idiomatic or more robust. This rule doesn't cover:
  - A null check on an optional value
  - A check on a value that decides a security or permission question
  - A tool runner parsing a model's tool input into the tool's declared type
  - A guard on reading into an error body that may not be an object, where that
    read would otherwise throw. The fields it reads still pass through as-is
- Code that validates, reorders, defaults or drops part of a request the caller
  built
- Code that fails on an enum member, union variant or field this version does
  not know
- A fix made to only one copy of logic that exists in more than one place
- A behavior change with no test that fails before the change and passes after it
- A hand-written list of fields, variants or names that generated code also
  carries, where a missed member would cause a bug, with no tripwire test
- A comment that restates the code, or that runs past three lines on a symbol
  that is not public
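
A minimal sketch of two of these rules: passing an unknown enum member through
instead of failing on it, and the comparison behind a tripwire test for a
hand-written field list. Every name here (`Status`, `Params`, `label`,
`copiedFields`, `missingFields`) is hypothetical, and reflection is one assumed
way to build the tripwire, not necessarily the one this repository uses.

```go
package main

import (
	"fmt"
	"reflect"
)

// Status is a hypothetical stand-in for a generated enum.
type Status string

const (
	StatusRunning Status = "running"
	StatusDone    Status = "done"
)

// Params is a hypothetical stand-in for a generated struct.
type Params struct {
	Model  string
	APIKey string
	UserID string
}

// label returns an unknown member as-is, so a newer API value doesn't fail.
func label(s Status) string {
	switch s {
	case StatusRunning:
		return "Running"
	case StatusDone:
		return "Done"
	default:
		return string(s)
	}
}

// copiedFields is a hypothetical hand-written list that has fallen behind Params.
var copiedFields = []string{"Model", "APIKey"}

// missingFields returns the fields of struct v that are absent from listed.
func missingFields(v any, listed []string) []string {
	seen := make(map[string]bool, len(listed))
	for _, name := range listed {
		seen[name] = true
	}
	var missing []string
	t := reflect.TypeOf(v)
	for i := 0; i < t.NumField(); i++ {
		if name := t.Field(i).Name; !seen[name] {
			missing = append(missing, name)
		}
	}
	return missing
}

func main() {
	fmt.Printf("%q\n", label("paused"))                // "paused"
	fmt.Println(missingFields(Params{}, copiedFields)) // [UserID]
}
```

A tripwire test would fail whenever `missingFields` returns anything, so a field
added by the generator can't be missed silently.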

## Don't report these

- A missing runtime check of an API response, a missing runtime type check of
  input the caller's types cover, or missing client-side validation. Don't
  suggest one as an idiom or for robustness. The exceptions are:
  - A value that decides a security or permission question
  - A read into an error body that may not be an object, where that read would
    otherwise throw. The fields it reads still pass through as-is
- What an application can do to its own process, credentials or telemetry
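
A minimal sketch of the error-body exception, assuming a JSON body and a
hypothetical `message` field and `errorMessage` helper. The only type guard is
on whether the body is an object. The field's own type is not checked.

```go
package main

import (
	"encoding/json"
	"fmt"
)

// errorMessage is a hypothetical helper; the "message" key is an assumption.
func errorMessage(raw []byte) (any, bool) {
	var body any
	if err := json.Unmarshal(raw, &body); err != nil {
		return nil, false
	}
	// The single-value form of this assertion would panic on a non-object body.
	obj, ok := body.(map[string]any)
	if !ok {
		return nil, false
	}
	// The value passes through as-is, whatever its type.
	msg, ok := obj["message"]
	return msg, ok
}

func main() {
	fmt.Println(errorMessage([]byte(`{"message": 42}`))) // 42 true
	fmt.Println(errorMessage([]byte(`"bad gateway"`)))   // <nil> false
}
```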

## This repository's own rules

The generator writes everything in this file outside this section. Rules for
reviewing this repository's hand-written code go here, and a change anywhere
else in the file belongs in the generator.

### Report these as Important, in addition to functional bugs

- A new or changed global flag whose tests do not set it both before and after
  the subcommand
- A constant field such as `Type` set on a Go SDK param struct, when the SDK's
  doc comment says the field can be elided
- A new prompt, full-screen view or browser launch that gives a script no way
  past it: neither a flag that skips it nor an error that names the alternative
- Text from an agent session's events, an input file or any API field, not only
  a name, printed to the terminal without the `termsafe` package,
  `render.Escape`, `timeline.Sanitize` or `%q`. Escaping for display is not a
  runtime check of the value
- A file added to `unescapedOutputFiles` in `internal/termsafe/termsafe_test.go`
- A new request header that carries a credential and is not in
  `sensitiveHeaders` in `internal/debugmiddleware`. `--debug` logs such a header
  in full
- A change to the credential order in `getDefaultRequestOptions` that is not
  also made in `warnIfMultipleAuthSources` and in `credWinner` in `authStatus`
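
A minimal sketch of the terminal-escaping and header-logging rules. It uses
`%q`, one of the escaping routes named in the list. `displayText`,
`redactedHeaders`, `debugHeaderLine` and the header names are hypothetical and
do not claim to match the shape of the real `sensitiveHeaders`.

```go
package main

import (
	"fmt"
	"net/http"
)

// displayText is hypothetical. %q turns control characters into visible escapes.
func displayText(s string) string {
	return fmt.Sprintf("%q", s)
}

// redactedHeaders is a hypothetical set keyed by canonical header name.
var redactedHeaders = map[string]bool{
	"Authorization": true,
	"X-Api-Key":     true,
}

// debugHeaderLine is hypothetical. Any header missing from the set is logged in full.
func debugHeaderLine(name, value string) string {
	if redactedHeaders[http.CanonicalHeaderKey(name)] {
		value = "[redacted]"
	}
	return name + ": " + value
}

func main() {
	fmt.Println(displayText("job\x1b[2J"))                // "job\x1b[2J"
	fmt.Println(debugHeaderLine("x-api-key", "secret"))   // x-api-key: [redacted]
	fmt.Println(debugHeaderLine("x-new-token", "secret")) // x-new-token: secret
}
```

The last call is the case to report: a credential header that nobody added to
the set leaks its value.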

### Don't report these

- A credential value printed by `ant auth print-credentials`
- A flag read on the command that declares it, such as `--workspace-id` on
  `ant auth login`
- `os.Exit` after a failed credential step in `getDefaultRequestOptions`, whose
  signature has no error to return
- A missing `t.Parallel()` in a test that uses `t.Setenv`, which panics in a
  parallel test, or the package-level `Command`
- `net/http` requests to the OAuth token endpoint through
  `config.NewTokenHTTPClient()`
- Control characters in a returned error, which `cmd/ant/main.go`
  escapes when it prints the error
- A `bump go sdk` line under Chores in `CHANGELOG.md`
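
A minimal sketch of why control characters in a returned error are safe when the
print site escapes them. `escapeControl`, `loadAgent` and the `\xNN` output
format are hypothetical, and keeping newlines is an assumption; this is not the
code in `cmd/ant/main.go`.

```go
package main

import (
	"fmt"
	"strings"
	"unicode"
)

// escapeControl is hypothetical. It rewrites every control rune except newline as \xNN.
func escapeControl(s string) string {
	var b strings.Builder
	for _, r := range s {
		if unicode.IsControl(r) && r != '\n' {
			fmt.Fprintf(&b, `\x%02x`, r)
			continue
		}
		b.WriteRune(r)
	}
	return b.String()
}

// loadAgent is hypothetical. It puts the raw name into the error unescaped.
func loadAgent(name string) error {
	return fmt.Errorf("agent %s not found", name)
}

func main() {
	// Escaping happens once, where the error is printed.
	if err := loadAgent("a\x1b[31m"); err != nil {
		fmt.Println(escapeControl(err.Error())) // agent a\x1b[31m not found
	}
}
```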
