# Security Policy

Thank you for helping us keep the SDKs, and the systems they interact with, secure.

## Reporting Security Issues

This SDK is maintained by [Anthropic](https://www.anthropic.com/).

The security of our systems and user data is Anthropic’s top priority. We appreciate the work of security researchers who act in good faith to identify and report potential vulnerabilities.

Our security program is managed on HackerOne, and we ask that any validated vulnerability in this SDK be reported through the HackerOne [submission form](https://hackerone.com/4f1f16ba-10d3-4d09-9ecc-c721aad90f24/embedded_submissions/new).

## Anthropic Bug Bounty

Our Bug Bounty Program Guidelines are defined on our [HackerOne program page](https://hackerone.com/anthropic).
